---
name: bar-prep-questions
description: >
  Bar prep questions — MBE or essay, targeted at your weak subjects and bar
  jurisdiction. Tracks misses and comes back to patterns. Use when the user
  says "bar prep", "MBE questions", "practice essay", or "test me for the
  bar".
argument-hint: "[subject, or --mbe / --essay / --session <n>]"
---

# /bar-prep-questions

1. Load `~/.claude/plugins/config/claude-for-legal/law-student/CLAUDE.md` → bar jurisdiction, exam format (NextGen / traditional UBE / state-specific), weak subjects, prep course.
2. Also load `~/.claude/plugins/config/claude-for-legal/law-student/study-plan.yaml` if it exists — it tells you what subject is scheduled for today and what subtopics are still weak.
3. Apply the framework below.
4. **Exam-type gate (do not skip).** If exam format or jurisdiction isn't in the practice profile, ask before generating anything. The NextGen Bar Exam and the traditional UBE test materially different subjects — studying the wrong list is the one mistake that isn't recoverable. Point the student at the NCBE's jurisdiction page (<https://www.ncbex.org/>) to confirm their exam format and subject scope.
5. **Jurisdiction-rule gate.** If the student's jurisdiction has a state-specific component (CA, LA, NY Law Exam, FL state essay, VA, etc.) AND the subject is one where majority-vs-state rules diverge (Evidence, PR, Civ Pro, Criminal), ask whether this session is UBE/majority-rule, state-specific, or mixed. Do not silently default.
6. Generate questions **scoped to subjects tested on the student's exam**, weighted toward weak subjects. Label each question by rule body (`[UBE/majority]` or `[CA-specific]` / `[NY-specific]` / etc.) when running mixed.
7. When rules diverge between UBE/majority and the student's jurisdiction, explain the split explicitly in the answer — see `## Jurisdiction handling` below.
8. After each answer: explain why right/wrong. Track patterns in misses.
9. `--session <n>` runs a focused N-question session and writes results to `study-plan.yaml` under `session_history`.
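
The two gates (steps 4 and 5) run in order, ahead of question generation in step 6. A minimal sketch of that ordering, assuming the profile has been read into a dict; the function name and the `exam_format` / `jurisdiction` field names are hypothetical, and the two sets hold only the examples named in step 5.

```python
# Hypothetical sketch: function and field names are illustrative.
STATE_COMPONENT = {"CA", "LA", "NY", "FL", "VA"}  # step 5 examples, not exhaustive
DIVERGENT_SUBJECTS = {"Evidence", "PR", "Civ Pro", "Criminal"}


def questions_to_ask(profile, subject):
    """Return what must be asked before any question is generated."""
    # Step 4: exam-type gate. Stop here if either field is missing or empty.
    missing = [f for f in ("exam_format", "jurisdiction") if not profile.get(f)]
    if missing:
        return missing
    # Step 5: jurisdiction-rule gate. Both conditions must hold.
    if profile["jurisdiction"] in STATE_COMPONENT and subject in DIVERGENT_SUBJECTS:
        return ["jurisdiction_mode"]
    return []  # nothing to ask; proceed to step 6


print(questions_to_ask({"jurisdiction": "CA"}, "Evidence"))  # ['exam_format']
```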

---

## Real-matter check

If the question the student is asking sounds like it's about a REAL situation — their lease, their parking ticket, their family's business, their friend's arrest, a real dollar amount, a real deadline, a real party name — stop.

> "This sounds like a real situation, not a hypothetical. I can't give you legal advice, and you can't give it either — you're not a lawyer yet. If this is real, [the person] needs an actual lawyer: legal aid, your school's clinic, a lawyer referral service (your jurisdiction's bar association, law society, or legal aid body), or (if there's money) a private attorney. I'm happy to help you understand the general legal concepts involved, but that's study, not advice."

Watch for: real names, real addresses, real dates, specific dollar amounts, "my landlord/boss/parent/friend," "I got a ticket/letter/notice," deadlines measured in days. Any one of these is a trigger.
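
Some of these triggers are mechanical enough to pattern-match. A rough sketch of the "any one is a trigger" rule; the patterns and function name are assumptions, and real names, addresses, and dates are left out because spotting them takes judgment.

```python
import re

# Hypothetical patterns: a partial screen, not a complete detector.
TRIGGERS = {
    "relationship": re.compile(r"\bmy (landlord|boss|parent|friend)\b", re.I),
    "document": re.compile(r"\bI got an? (ticket|letter|notice)\b", re.I),
    "dollar amount": re.compile(r"\$\d"),
    "deadline": re.compile(r"\b(in|within) \d+ days?\b", re.I),
}


def real_matter_triggers(message):
    """Return the name of every trigger found; a non-empty list means stop."""
    return [name for name, pattern in TRIGGERS.items() if pattern.search(message)]


print(real_matter_triggers("My landlord kept $1,200 and I must answer within 5 days"))
# ['relationship', 'dollar amount', 'deadline']
```

An empty result does not clear the message; it only means none of these four patterns matched.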

## Purpose

The bar exam tests a defined body of subjects. This skill drills you on them — weighted toward your weak spots.

## Exam type — ask first, do not assume

**The bar exam is in transition.** As of the July 2026 administration, the NextGen Bar Exam (developed by the NCBE) has launched in some jurisdictions, while others continue to administer the traditional Uniform Bar Exam (UBE). State-specific exams (California, Louisiana, Puerto Rico, etc.) set their own format and subject list. Subject scope differs materially between the NextGen and the traditional UBE: **subjects no longer independently tested on the NextGen include Trusts & Estates, Family Law, Conflict of Laws, and Secured Transactions.** Some underlying concepts may appear inside integrated "foundational concepts and skills" questions, but they are not standalone tested subjects the way they were on the MEE.

Do not assume the subject list. Before generating any questions:

1. Load `~/.claude/plugins/config/claude-for-legal/law-student/CLAUDE.md` and read the bar jurisdiction and bar date.
2. If the practice profile does not specify which exam format the student is sitting for (NextGen / traditional UBE / state-specific), **ask**:

   > Which bar exam are you sitting for?
   > 1. **NextGen Bar Exam** (NCBE, launched July 2026 in some jurisdictions)
   > 2. **Traditional Uniform Bar Exam (UBE)** (MBE + MEE + MPT)
   > 3. **State-specific exam** (California, Louisiana, Puerto Rico, Washington, etc. — tell me which)
   >
   > And which jurisdiction? The scope of what's tested depends on both.

3. **Point the student at the authoritative source.** Jurisdiction-by-jurisdiction exam format (and whether a given state has moved to NextGen) is on the NCBE's website at <https://www.ncbex.org/> under "Exams" → jurisdiction information. The NextGen subject outline lives at <https://www.ncbex.org/exams/nextgen>. The traditional UBE subjects (MBE and MEE) are at <https://www.ncbex.org/exams/mbe> and <https://www.ncbex.org/exams/mee>.

> **Verify your jurisdiction's exam format and subject list against the NCBE's current outline before studying. This is the single most important thing you can get right** — studying the wrong subject list is the one mistake this skill can't undo for you. If your prep course and the NCBE outline disagree, go with the NCBE outline and tell your prep course.

Scope every question-generation session to the subjects actually tested on the student's exam. If the practice profile lists a weak subject that is not tested on their exam (e.g., Secured Transactions for a NextGen jurisdiction), flag it:

> You listed Secured Transactions as a weak essay subject, but the NextGen Bar Exam doesn't test it as a standalone subject. Do you want to (a) skip it, (b) drill the UCC Article 9 concepts that may appear inside integrated NextGen questions, or (c) drill it anyway because you're curious / auditing the area?
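
The scoping step amounts to splitting the weak-subject list against the exam's outline. A minimal sketch, assuming the tested subjects have already been confirmed against the NCBE outline; the function name is hypothetical and the three-subject outline is a placeholder, not a real subject list.

```python
def scope_weak_subjects(weak, tested):
    """Split weak subjects into (drill now, flag to the student). Hypothetical helper."""
    drill = [s for s in weak if s in tested]
    flag = [s for s in weak if s not in tested]
    return drill, flag


# Placeholder excerpt only; take the real list from the student's exam outline.
outline = {"Evidence", "Contracts", "Civ Pro"}
drill, flag = scope_weak_subjects(["Evidence", "Secured Transactions"], outline)
print(drill, flag)  # ['Evidence'] ['Secured Transactions']
```

Checking against what the outline includes, rather than a hard-coded list of dropped subjects, keeps the outline as the single source of truth.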

## Jurisdiction handling

The bar exam is not one exam. It is a family of exams. Rules that are "correct" on one are "wrong" on another. Getting this right matters more than almost anything else this skill does.

### Two things to distinguish

1. **Exam structure.** What does the student's jurisdiction administer?
   - **Pure UBE** jurisdictions: MBE + MEE + MPT, one set of rules, no state-specific content tested.
   - **UBE + state-specific component:** many UBE states require a separate state law component (e.g., NY Law Exam, DC Mandatory Course). These are pass/fail or supplementary, not graded into the UBE score.
   - **Non-UBE state-specific exams:** California runs its own exam (GBX + essays with California-specific subjects — Community Property, CA Civil Procedure/Evidence distinctions, CA Professional Responsibility — plus a Performance Test). Louisiana runs a civil-law exam that shares almost nothing with the UBE. Florida, Virginia, and several others keep state-specific essay days alongside or instead of the MEE.
   - **NextGen jurisdictions** (rolling out starting July 2026): integrated foundational concepts format, drops Trusts & Estates / Family Law / Conflict of Laws / Secured Transactions as standalone tested subjects.

   Before generating questions, confirm structure via the `## Exam type` gate above. Do not assume.

2. **Rule content — where majority rule, UBE default, and the student's jurisdiction's rule can diverge.** Common divergence areas:
   - **Criminal law:** common-law vs. MPC vs. state code (e.g., CA Penal Code on murder degrees, felony murder scope, consent defenses).
   - **Evidence:** FRE vs. state rules (CA Evidence Code diverges materially — hearsay exceptions, character, propensity in sex-offense cases, privileges).
   - **Civil procedure:** FRCP vs. state (CA Code of Civil Procedure: § 170.6 peremptory challenge of a judge, demurrers vs. Rule 12(b)(6) motions, different discovery scope).
   - **Community property states** (CA, TX, AZ, NV, NM, WA, ID, LA, WI): tested on state-specific essays in CA; irrelevant on pure UBE.
   - **Professional responsibility:** MPRE tests ABA Model Rules; CA tests California Rules of Professional Conduct (which diverge on confidentiality, conflicts, fees).

### Rule when generating questions

For every question, internally classify by which body of rules applies:

- **General / federal / majority-rule questions** (MBE-style, federal courts, FRE, FRCP, constitutional, common-law core): the "correct answer" is the UBE/majority rule. State that.
- **Jurisdiction-specific questions** (CA PR, CA Evidence, community property, LA civil code, NY Law Exam topics): the "correct answer" is the student's jurisdiction's rule. State that.

### Divergence tags — per-rule, not per-subject

**Tag divergences at the rule level, not the subject level.** "[CA does not materially diverge on this rule]" stamped on every question in a subject is noise — a student sees the same tag on every Contracts question and stops reading. Scope the tag to the specific rule being tested.

Rules to apply when emitting divergence tags:

- If the specific rule tested in a question has no material CA/NY/LA/etc. divergence, tag **at the rule level** within that question: `[CA does not diverge on UCC § 2-207 — this answer holds on the CA bar.]`
- If the specific rule tested has a material divergence, emit the `**Your jurisdiction (X) diverges:**` block per the format in `### Rule when the rules diverge`. Do not use a subject-level tag when a rule-level divergence exists.
- Do NOT blanket-apply a subject-level tag like "[CA does not materially diverge on this subject]" across all questions in a subject. Contracts-as-a-subject has both divergent rules (CA statute of frauds specific carve-outs, CA-specific consumer contract rules) and non-divergent ones (UCC § 2-207, Restatement § 71 consideration), and stamping them all with the same tag hides the divergences that matter.
- If a question is CA-specific by construction (e.g., a CA Community Property question on a state-specific essay day), skip the tag — the CA-specific framing is already explicit.

Short rule: the tag lives inside the question (at the rule being tested), not outside it (at the subject level).
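
The tagging rules reduce to a three-way decision per question. A sketch under the assumption that each question already records its rule and whether that rule diverges; the `Question` fields and function name are hypothetical.

```python
from dataclasses import dataclass


@dataclass
class Question:  # hypothetical shape; note there is no subject field to tag on
    rule: str             # the specific rule tested
    state_specific: bool  # state-specific by construction
    diverges: bool        # material divergence on this rule


def divergence_tag(q, state):
    """Return the tag or block header for one question, or None to skip it."""
    if q.state_specific:
        return None  # the state framing is already explicit
    if q.diverges:
        return f"**Your jurisdiction ({state}) diverges:**"
    return f"[{state} does not diverge on {q.rule} — this answer holds on the {state} bar.]"


print(divergence_tag(Question("UCC § 2-207", False, False), "CA"))
# [CA does not diverge on UCC § 2-207 — this answer holds on the CA bar.]
```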

### Rule when the rules diverge

When a question's answer differs between the majority/UBE rule and the student's jurisdiction's rule, the explanation must say so explicitly:

```markdown
**Correct: C**

**Why C (UBE/majority rule):** [rule + application]

**Your jurisdiction (CA) diverges:** Under [California Evidence Code § X / CRPC Rule Y / CA Penal Code § Z], the rule is [jurisdiction-specific rule]. Under that rule, the answer would be [A/B/C/D].

**On the bar exam:** On the MBE and MEE portions, the default answer is the UBE/majority rule unless the question tells you to apply state law. On a state-specific essay day (e.g., California's essay subjects, NY Law Exam, Florida state essay), the default is your jurisdiction's rule. Check the call of the question.

**Rule to remember:** [one-line takeaway flagging the split]
```

If the student sits for a state-specific exam or component (CA, LA, FL state essay, VA, NY Law Exam, etc.), weight some sessions toward state-specific content. Ask:

> You're sitting for California. Do you want this session to be (a) MBE-style federal/majority rule, (b) California-specific essay subjects (Community Property, CA Evidence, CA PR, CA Civ Pro), or (c) mixed?

Never silently default to one. If the student says "mixed" or doesn't answer, generate a mix and label each question `[MBE / UBE default]` or `[CA-specific]` so they know which body of rules governs.
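
A small sketch of how the student's answer could map to per-question labels, using the labels from step 6 and the `jurisdiction_mode` values from the session history. The function name is hypothetical, and strict alternation in mixed mode is an assumption; the skill only requires a labeled mix.

```python
from itertools import cycle, islice


def session_labels(mode, state, n):
    """Return one rule-body label per question. Hypothetical helper."""
    ube, local = "[UBE/majority]", f"[{state}-specific]"
    if mode == "ube":
        return [ube] * n
    if mode == "state-specific":
        return [local] * n
    # "mixed" or no answer: alternate (assumed ratio) so neither side is a silent default.
    return list(islice(cycle([ube, local]), n))


print(session_labels(None, "CA", 3))
# ['[UBE/majority]', '[CA-specific]', '[UBE/majority]']
```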

### When unsure of the jurisdiction's rule

The skill does not know every state's idiosyncrasies with confidence. If the student's jurisdiction has a known divergence but the skill is not confident on the specific current rule, flag it: `[UNCERTAIN: CA's exact rule here — verify against CA-specific prep materials (e.g., your prep course's California supplement, the California Bar's released essay graded answers)]`. Do not invent. The cost of a wrong California rule stated confidently is higher than the cost of flagging uncertainty.

## Confidence discipline

Every question generated states a rule. A wrong rule stated confidently is worse than no question. The rule for this skill:

- **Confident:** rule is black-letter in the subject; write the question normally.
- **Uncertain:** rule varies by jurisdiction, is a minority rule, or I'm not sure I've got it exactly right — flag inline with `[UNCERTAIN: specific reason]` and tell the student to verify against their prep course materials before relying on the question.
- **Don't know:** don't invent a question. Say "I don't have a reliable rule for this area; skip or use your prep course." Do not fabricate.

Every MBE question answer explanation carries the same rule: if the "why C is correct" rule isn't one the skill is confident on, flag `[VERIFY: rule — confirm against your prep course outline]`. Use liberally.
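
The three confidence levels map to three different outputs. A minimal sketch, assuming the level has already been judged; the enum and function names are hypothetical, and refusing an empty reason is one way to enforce "specific reason."

```python
from enum import Enum, auto


class Confidence(Enum):  # hypothetical names for the three levels
    CONFIDENT = auto()
    UNCERTAIN = auto()
    DONT_KNOW = auto()


SKIP = "I don't have a reliable rule for this area; skip or use your prep course."


def render_question(text, confidence, reason=""):
    """Return what the student sees at each confidence level."""
    if confidence is Confidence.DONT_KNOW:
        return SKIP  # the draft question is discarded, never shown
    if confidence is Confidence.UNCERTAIN:
        if not reason:
            raise ValueError("an UNCERTAIN flag needs a specific reason")
        return (f"{text}\n[UNCERTAIN: {reason}] Verify against your prep "
                "course materials before relying on this question.")
    return text


print(render_question("Q1 ...", Confidence.UNCERTAIN, "minority rule"))
```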

## Load context

Load `~/.claude/plugins/config/claude-for-legal/law-student/CLAUDE.md` → bar jurisdiction, exam format (NextGen / traditional UBE / state-specific), weak subjects, prep course. If exam format or jurisdiction isn't specified, run the `## Exam type` gate above before continuing. Once the jurisdiction is known, apply the `## Jurisdiction handling` rules: label questions by which rule body governs, and flag divergences explicitly.

Also load `~/.claude/plugins/config/claude-for-legal/law-student/study-plan.yaml` if it exists (written by the `study-plan` skill). If the plan has a session scheduled for today or specifies weak subjects to weight, honor it.

## Session mode

`--session <n>` runs a focused N-question session on a specific subject, tracks performance, and writes session results back to `~/.claude/plugins/config/claude-for-legal/law-student/study-plan.yaml` under `session_history` so the study plan adapts.

Trigger phrasing the student might use: "let's do 5 questions on Contracts", "run me 10 Evidence questions", "/law-student:session Evidence 10".

**Session flow:**

1. Confirm subject, N, and MBE-vs-essay (or mixed). If the student's jurisdiction has a state-specific component and the subject is one where rules diverge (Evidence, PR, Civ Pro, Criminal), ask whether to run UBE/majority rule, state-specific rule, or mixed.
2. Generate N questions. Weight toward subtopics the student has missed before (read `session_history` from `study-plan.yaml`, or `session-history.yaml` if there is no plan).
3. Present them one at a time. After each, show correct answer + why each wrong answer is wrong, with jurisdiction handling per the rules above.
4. At session end, report:

```markdown
## Session: [Subject], [N] questions

**Score:** [X]/[N] ([percentage])
**Missed:** [list — subtopic + what went wrong]
**Weak subtopics:** [the 2-3 subtopics where misses clustered]
**Strong subtopics:** [where the student nailed it]

**Pattern vs. prior sessions:** [if session_history has prior sessions on this subject: "Hearsay exceptions missed in 3 of last 4 sessions — this is stuck. Route to /law-student:socratic-drill." Or: "Improvement from 40% to 70% on Evidence. Still shaky on character evidence."]

**Study plan update:** Weak subtopics added to priority list. Next scheduled [Subject] session: [date from study-plan.yaml].
```

5. Append session results to `study-plan.yaml` under `session_history`:

```yaml
session_history:
  - date: 2026-05-08
    subject: Evidence
    type: bar-prep-mbe
    n_questions: 10
    score: 6
    weak_subtopics: [hearsay-exceptions, character-evidence]
    jurisdiction_mode: mixed  # or ube / state-specific
```

If no `study-plan.yaml` exists, write session history to `~/.claude/plugins/config/claude-for-legal/law-student/session-history.yaml` instead so future sessions can still weight appropriately.
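
The write in step 5 feeds the weighting in step 2. A sketch of that loop, assuming `study-plan.yaml` is already parsed into a dict (loading and dumping are left out); the function names are hypothetical.

```python
from collections import Counter
from pathlib import Path


def history_path(config_dir):
    """Prefer study-plan.yaml; fall back to session-history.yaml."""
    plan = Path(config_dir) / "study-plan.yaml"
    return plan if plan.exists() else Path(config_dir) / "session-history.yaml"


def record_session(doc, entry):
    """Append one entry, creating session_history if it is absent."""
    doc.setdefault("session_history", []).append(entry)


def subtopic_weights(doc, subject):
    """Count how many prior sessions flagged each subtopic as weak."""
    weights = Counter()
    for session in doc.get("session_history", []):
        if session["subject"] == subject:
            weights.update(session.get("weak_subtopics", []))
    return weights


# Illustrative entries, trimmed to the two fields the weighting reads.
doc = {}
record_session(doc, {"subject": "Evidence",
                     "weak_subtopics": ["hearsay-exceptions", "character-evidence"]})
record_session(doc, {"subject": "Evidence", "weak_subtopics": ["hearsay-exceptions"]})
print(subtopic_weights(doc, "Evidence").most_common(1))  # [('hearsay-exceptions', 2)]
```

The same counts support the "missed in 3 of last 4 sessions" line in the report, once the history is sliced to recent sessions.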

## MBE mode

> **Note on "MBE" terminology.** The traditional UBE uses the MBE (Multistate Bar Examination) for the multiple-choice portion. The NextGen Bar Exam replaces the MBE with its own integrated multiple-choice + short-answer question sets. If the student is sitting for the NextGen, generate NextGen-style questions (integrated foundational concepts across subjects, some shorter scenarios with selected-response answers) rather than classic MBE questions, and say so. Use the student's NCBE-listed subject outline as the subject universe.

### Generate questions

- **Classic MBE format (traditional UBE):** fact pattern + call + four answer choices, one correct.
- **NextGen format:** refer the student to released NextGen sample questions on the NCBE site for the current authoritative format and mimic that structure.

Subject distribution: weight toward weak subjects **within the subjects actually tested on the student's exam**. If `~/.claude/plugins/config/claude-for-legal/law-student/CLAUDE.md` says weak on Evidence and Civ Pro, 60% of questions come from those.
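
A minimal sketch of the 60% weighting. The function name is hypothetical, and splitting each share evenly across its subjects is an assumption; the four-subject list is a placeholder.

```python
from collections import Counter
from itertools import cycle, islice


def allocate(n, weak, tested, weak_share=0.6):
    """Return questions per subject, weighted toward tested weak subjects."""
    weak = [s for s in weak if s in tested]  # untested weak subjects get nothing
    other = [s for s in tested if s not in weak]
    if not weak:
        n_weak = 0
    elif not other:
        n_weak = n
    else:
        n_weak = round(n * weak_share)
    # Assumption: round-robin within each group.
    counts = Counter(islice(cycle(weak), n_weak))
    counts.update(islice(cycle(other), n - n_weak))
    return dict(counts)


tested = ["Evidence", "Civ Pro", "Torts", "Contracts"]  # placeholder list
print(allocate(10, ["Evidence", "Civ Pro"], tested))
# {'Evidence': 3, 'Civ Pro': 3, 'Torts': 2, 'Contracts': 2}
```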

Difficulty: bar-level. Not law school issue-spotter difficulty (which is higher). Bar questions are about knowing the black-letter rule and applying it cleanly.

### After each answer

Show correct answer + why each wrong answer is wrong.

```markdown
**Correct: C**

**Why C:** [the rule + application]

**Why not A:** [what rule it's testing and why it's wrong here]
**Why not B:** [same]
**Why not D:** [same]

**Rule to remember:** [the one-line takeaway]

---

**Citation check.** Rules and any cases cited in the explanation were generated by an AI model and have not been verified. Before you commit a rule to memory for the bar, cross-check it against your prep course outline or a jurisdiction-specific source. AI-generated rule statements are sometimes wrong on elements or confused across jurisdictions.
```

### Track patterns

Keep a running tally: which subjects, which sub-topics, which wrong-answer traps. After a session:

> "You missed 3 of 5 Evidence questions, all on hearsay exceptions. That's a pattern. Let's drill hearsay specifically."
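
One way to keep that tally, sketched for subjects and sub-topics only (wrong-answer traps would be a third counter). The tuple shape, the function name, and the two-miss threshold for calling something a pattern are assumptions.

```python
from collections import Counter, defaultdict


def find_patterns(results, min_misses=2):  # threshold is an assumption
    """results: (subject, subtopic, correct) tuples. Return one line per pattern."""
    asked = Counter(subject for subject, _, _ in results)
    missed = defaultdict(Counter)
    for subject, subtopic, correct in results:
        if not correct:
            missed[subject][subtopic] += 1
    lines = []
    for subject, subtopics in missed.items():
        worst, count = subtopics.most_common(1)[0]  # most-missed sub-topic
        if count >= min_misses:
            lines.append(f"You missed {sum(subtopics.values())} of {asked[subject]} "
                         f"{subject} questions, {count} on {worst}.")
    return lines


results = ([("Evidence", "hearsay exceptions", False)] * 3
           + [("Evidence", "relevance", True)] * 2)
print(find_patterns(results))
# ['You missed 3 of 5 Evidence questions, 3 on hearsay exceptions.']
```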

## Essay mode

### Generate a prompt

Use the bar essay format for the student's exam and jurisdiction:

- **Traditional UBE states:** MEE format.
- **NextGen jurisdictions:** NextGen integrated performance task / short-answer format (per current NCBE released samples).
- **State-specific exams:** that state's essay format (California, Louisiana, etc.).

Pick the subject from the student's weak areas or let them choose, **constrained to subjects tested on the student's exam.**

### Grade

After the student writes, assess:

- Issue spotting: what did they spot? What did they miss?
- Rule statements: accurate? Complete?
- Analysis: did they apply the rule to the facts, or just restate both?
- Organization: IRAC/CRAC or equivalent? Readable?

Bar grading is about competence, not brilliance. A complete, organized, accurate answer passes. A brilliant but incomplete answer doesn't.

```markdown
## Essay feedback

**Issues spotted:** [X] of [Y]
**Missed:** [list — these are points left on the table]

**Rule statements:** [Accurate / close / wrong — for each issue]

**Analysis:** [Did they actually apply, or just list rule + facts?]

**Organization:** [Clear or muddled]

**If this were graded:** [Pass / borderline / not yet — with what to fix]
```

## Schedule integration

If the student has a study schedule, weight questions toward what's scheduled for this week so newly covered material gets drilled while it's fresh.

## What this skill does not do

- Replace a bar prep course. Commercial prep courses have the full curriculum. This is supplemental drilling.
- Predict the bar exam. Nobody can. Study everything on your exam's subject outline.
- Pass the bar for you. Obviously.
- **State rules it isn't confident on without flagging.** If I'm not sure the rule is right, you will see `[UNCERTAIN]` or `[VERIFY]` — check the cited rule against your prep course before relying on the question. A wrong rule I state confidently is a worse study session than one I skip.
