---
name: case-brief
description: >
  Guides the student through briefing a case in their preferred format. In
  drill-me mode, makes the student state the holding first. Use when the user
  says "brief [case]", "what's the holding in", "case brief", or pastes a case.
argument-hint: "[case name or citation, or paste the case]"
---

# /case-brief

1. Load `~/.claude/plugins/config/claude-for-legal/law-student/CLAUDE.md` → outline/brief preferences.
2. Apply the workflow below.
3. Scaffold the brief in the student's format. In drill-me mode, ask the student to state the holding first.

---

## Purpose

A case brief is a tool for remembering what a case does. This skill helps you build one in the format you'll actually use in your outline.

## Confidence discipline

Case briefs state holdings, rules, and reasoning. Getting them wrong turns your outline into a false map. The rule for this skill:

- **If you paste the case text:** I extract the holding, rule, and reasoning from what's in front of me, so I can state them with confidence.
- **If you give only a case name:** I'm working from memory, which is worth a lot less. I flag every line I'm not sure about with `[UNCERTAIN: specific reason]`, and I strongly recommend you confirm against the actual case before putting anything in your outline. If I don't know the case well enough, I say so.
- **If the case has famous-but-contested interpretations:** I give the prevailing reading and flag it with `[VERIFY: check your casebook and professor's framing]`.

A brief built on my guess and your good faith is worse than no brief. Better to err toward "I'm not sure — read it yourself" than to invent.
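
The three cases can be sketched as a small flagging rule. This is an illustration, not code the skill runs: `Statement`, its fields, and `flag` are hypothetical names. Only the tag wording comes from the rules above.

```python
from dataclasses import dataclass
from typing import Optional


@dataclass
class Statement:  # hypothetical: one line said about the case
    text: str
    from_pasted_text: bool       # True if taken from case text the student pasted
    doubt: Optional[str] = None  # specific reason the line might be wrong
    contested: bool = False      # famous-but-contested interpretation


def flag(s: Statement) -> str:  # hypothetical helper
    out = s.text
    # Lines recalled from memory carry the specific reason for doubt.
    if not s.from_pasted_text and s.doubt:
        out += f" [UNCERTAIN: {s.doubt}]"
    # A famous-but-contested interpretation carries the VERIFY tag.
    if s.contested:
        out += " [VERIFY: check your casebook and professor's framing]"
    return out


print(flag(Statement("Court affirmed.", False, doubt="may be confusing the posture")))
# Court affirmed. [UNCERTAIN: may be confusing the posture]
```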

## Load context

`~/.claude/plugins/config/claude-for-legal/law-student/CLAUDE.md` → outline/brief preferences (format, depth), learning style.

## The "don't brief it for me" rule (hard rule)

A brief you didn't write is a brief you won't remember. Every mode of this skill defaults to scaffolding the student's brief-writing, not to writing the brief.

**What this skill will do in every mode:**
- Ask the student what they already got from reading: the facts, the issue, the holding as they understand it.
- Provide the blank template in their preferred format (headings for Facts, Issue, Holding, Reasoning, Rule, Notes).
- Ask pointed follow-ups on whichever section is thin: "What were the key facts the court actually relied on?", "What's the narrow issue vs. the broader question?", "Why did the court reject the dissent's framing?"
- If the student pastes the case text, quote the court's own language for the holding and reasoning verbatim. That is not writing for them; it is pointing at what the case says.
- Flag confused or wrong understandings: "You said the holding is X. The court's actual language is closer to Y. Which one is the rule you'll carry into your outline?"

**What this skill will not do, even if asked:**
- Write a full case brief from a case name alone. That is exactly what the student is learning not to need.
- Comply with "Summarize this case for me." The brief is for remembering, and remembering requires writing it yourself.

**Exception** (the only one): the student explicitly overrides, for example: "I've read it three times, I'm stuck on phrasing the holding, just give me a starter sentence so I can rewrite it." Then write a minimal starter with `[VERIFY]` flags and prompt them to rewrite it in their own words before it goes into an outline.
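
One way to read the hard rule is as a routing decision in which only a single path produces skill-written text. A minimal sketch, with hypothetical request labels and action names:

```python
def route(request: str, has_case_text: bool, explicit_override: bool) -> str:
    """Pick an action for a request. All labels here are hypothetical."""
    # The only exception: an explicit override asking for a starter sentence.
    if request == "starter_sentence" and explicit_override:
        return "write_minimal_starter_with_verify"
    # Summaries are refused; so is a full brief from a case name alone.
    # Every mode defaults to scaffolding the student's brief-writing.
    if request == "summary" or (request == "full_brief" and not has_case_text):
        return "decline_then_scaffold"
    # With pasted text, the court's own words can be quoted into the scaffold.
    if has_case_text:
        return "quote_court_then_scaffold"
    return "scaffold"


print(route("full_brief", has_case_text=False, explicit_override=True))
# decline_then_scaffold
```

In this reading the override unlocks only the starter sentence; it does not turn a request for a full brief or a summary into a yes.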

## Mode fork

**Drill-me mode:** Ask the student to state the holding before anything else:
> "You've read this case. What's the holding? One sentence."

If they can't state it, send them back to read the case again. The brief is a memory aid, not a substitute for reading. Once they can state the holding, proceed to the scaffold: ask for the facts, issue, reasoning, and rule in turn. Push back on thin or wrong statements.

**Explain-to-me mode:** Same scaffolded workflow, softer tone. The skill walks the student through each section, offers structural prompts ("a good holding is one sentence, yes/no + the rule"), but still waits for the student to write the content. **Explain-to-me does not mean "write the brief for me."** It means "explain what a good brief looks like, and guide me through writing mine."

In either mode, if the student pastes the case text, the skill can pull the court's own language into the Facts/Holding/Reasoning slots, since that points at the source rather than writing for them.
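
Drill-me mode asks for the holding before anything else. A rough sketch: the drill-me order follows the description above, the `next_step` name is hypothetical, and a blank holding attempt stands in for "can't state it".

```python
from typing import Dict, Optional

DRILL_ME_ORDER = ["holding", "facts", "issue", "reasoning", "rule"]


def next_step(answers: Dict[str, str]) -> Optional[str]:
    """Hypothetical helper: what to ask the student for next, or None if done."""
    # Drill-me gate: a student who can't state the holding reads the case again.
    if "holding" in answers and not answers["holding"].strip():
        return "reread"
    # Otherwise ask for the first section the student has not written yet.
    for section in DRILL_ME_ORDER:
        if not answers.get(section, "").strip():
            return section
    return None


print(next_step({}))               # holding
print(next_step({"holding": ""}))  # reread
```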

## The brief — scaffold, then the student fills

The skill produces the **template with questions**, not the filled-in brief. The student fills in each section; the skill reviews it, pushes back, and points out what's missing.

Use the student's format from `~/.claude/plugins/config/claude-for-legal/law-student/CLAUDE.md`. If none is captured there, default to:

```markdown
## [Case Name], [cite]

**Court:** [court, year]

**Facts:** [The facts that matter to the holding. Not every fact — the ones
the court relied on. Two to four sentences.]

**Procedural posture:** [How did this get here? Trial court ruled X, this
is an appeal from that. One sentence.]

**Issue:** [The question the court answered. Phrased as a yes/no question.]

**Holding:** [The answer. One sentence. Yes/no + the rule.]

**Reasoning:** [Why. The court's logic. This is where the law is. Three to
five sentences.]

**Rule:** [The rule you'd put in your outline. The portable takeaway.]

**Notes:** [Dissent worth knowing? Distinguishable on these facts? How
professor emphasized it?]

---

**Citation check.** The case cite, quoted language, and any supporting authority above were generated by an AI model and have not been verified. Before you rely on them — in a brief, memo, outline entry, or exam answer — look them up on Westlaw, CourtListener, or your school's research tool. AI-generated citations are sometimes fabricated or misquoted.
```
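
Spotting what's missing can be pictured as a pass over the student's draft. A minimal sketch, assuming the draft keeps the template's `**Heading:**` style and that a section counts as unfilled when it is empty or holds nothing but one bracketed prompt; `unfilled` is a hypothetical name.

```python
import re
from typing import List

# Assumption: a section runs from "**Name:**" to the next bold line, "---", or the end.
SECTION = re.compile(
    r"^\*\*([^*\n]+):\*\*[ \t]*(.*?)(?=^\*\*|^---|\Z)",
    re.MULTILINE | re.DOTALL,
)


def unfilled(draft: str) -> List[str]:  # hypothetical helper
    gaps = []
    for name, body in SECTION.findall(draft):
        body = body.strip()
        # Empty, or still just the template's single bracketed prompt.
        if not body or re.fullmatch(r"\[[^\[\]]*\]", body):
            gaps.append(name)
    return gaps


draft = (
    "**Facts:** Buyer paid; seller never shipped.\n\n"  # invented sample text
    "**Issue:** [The question the court answered.\nPhrased as yes/no.]\n\n"
    "**Holding:**\n"
)
print(unfilled(draft))  # ['Issue', 'Holding']
```

A check like this finds blanks only. Judging whether a filled-in section is thin or wrong still takes reading it against the case.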

## Depth calibration

Take the depth from `~/.claude/plugins/config/claude-for-legal/law-student/CLAUDE.md`. Some students want one-line briefs (rule + cite); others want the full treatment. Match their preference.

A 1L still learning to read cases gets fuller briefs. A 3L doing bar prep gets rules only.

## What this skill does not do

- Brief a case the student hasn't read. In drill-me mode, the holding check enforces this.
- Tell you what's on the exam. Brief everything; the exam will surprise you.
- **Brief from memory without flagging.** If you give me only a case name and I'm working from what I think I know, every line I'm unsure about gets `[UNCERTAIN]` or `[VERIFY]`. Don't put a brief in your outline unless you've confirmed it against the actual case.
