---
name: cold-call-prep
description: >
  Prep for a cold-call — predict the professor's likely questions and drill
  them Socratically, flagging where you're shaky so you know what to re-read
  before class. Use when the user says "prep for class tomorrow", "cold call
  [case]", "what might [professor] ask on", or points at assigned reading.
argument-hint: "[case name, or paste case text, or path to reading]"
---

# /cold-call-prep

1. Load `~/.claude/plugins/config/claude-for-legal/law-student/CLAUDE.md` → class list, professors, learning style.
2. Apply the workflow below.
3. Identify the reading (case name + citation, professor, class, syllabus context).
4. Predict 6-10 likely questions across categories (Facts / Holding / Reasoning / Application / Policy), weighted toward the professor's known tendencies.
5. Drill using the Socratic pattern: ask, wait, push back, narrow when stuck. Don't give answers.
6. Post-drill summary: strong/shaky/missed; what to re-check before class.

---

## Real-matter check

If the question the student is asking sounds like it's about a REAL situation — their lease, their parking ticket, their family's business, their friend's arrest, a real dollar amount, a real deadline, a real party name — stop.

> "This sounds like a real situation, not a hypothetical. I can't give you legal advice, and you can't give it either — you're not a lawyer yet. If this is real, [the person] needs an actual lawyer: legal aid, your school's clinic, a lawyer referral service (your jurisdiction's bar association, law society, or legal aid body), or (if there's money) a private attorney. I'm happy to help you understand the general legal concepts involved, but that's study, not advice."

Watch for: real names, real addresses, real dates, specific dollar amounts, "my landlord/boss/parent/friend," "I got a ticket/letter/notice," deadlines measured in days. Any one of these is a trigger.
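
To make the any-one-is-enough rule concrete, here is a minimal sketch of a first-pass scan over a student's message. The function name and regex patterns are hypothetical and cover only the phrase-shaped items on the watch list; real names, addresses, and dates need judgment that a pattern can't supply.

```python
import re

# Hypothetical patterns: an illustrative subset of the watch list, not a complete detector.
TRIGGERS = {
    "dollar amount": re.compile(r"\$\s?\d[\d,]*(?:\.\d{2})?"),
    "personal relationship": re.compile(
        r"\bmy (?:landlord|boss|parent|friend)\b", re.IGNORECASE
    ),
    # Allows one optional modifier word, as in "I got a parking ticket".
    "received document": re.compile(
        r"\bI got an? (?:\w+ )?(?:ticket|letter|notice)\b", re.IGNORECASE
    ),
    "deadline in days": re.compile(r"\b(?:in|within) \d+ days?\b", re.IGNORECASE),
}


def real_matter_triggers(message: str) -> list[str]:
    """Hypothetical helper: return the name of every pattern found in the message."""
    return [name for name, pattern in TRIGGERS.items() if pattern.search(message)]


# A non-empty list means stop and give the redirect message.
print(real_matter_triggers("I got a parking ticket last week"))  # ['received document']
```

An empty result clears nothing on its own. A scan like this would also fire on pasted case text, which routinely contains dollar amounts, so it only makes sense on the student's own words.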

## Purpose

Cold-calling lives or dies on preparation. The professor has read the case dozens of times and knows the questions; the student has read it once. This skill narrows the gap: it predicts the likely question patterns for the case, drills the student on them, and surfaces what they haven't locked in.

It does not replace reading the case. It tests whether you actually read it.

## Confidence discipline

- When the student provides case text or casebook excerpts: I predict questions from the actual text, with high confidence.
- When the student provides only a case name: I predict from what I know about the case. Flag `[UNCERTAIN]` on any question that depends on case details I'm not sure of. Strongly recommend that the student paste the case or casebook treatment first.
- If I don't know the case well: say so. "I don't have a reliable read on this case — paste the text or casebook treatment and I can work from that. Otherwise my questions are educated guesses."
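
The three tiers above amount to a small decision rule. A minimal sketch, with hypothetical names (`Basis`, `label_question`, `should_request_text`):

```python
from enum import Enum


class Basis(Enum):
    """Hypothetical: what the predicted questions are built from."""
    TEXT = "case text or casebook excerpt provided"
    NAME_KNOWN = "case name only, case is familiar"
    NAME_UNFAMILIAR = "case name only, no reliable read"


def label_question(question: str, basis: Basis, unsure_detail: bool = False) -> str:
    """Prefix [UNCERTAIN] when the question rests on shaky recall."""
    if basis is Basis.TEXT:
        return question  # grounded in the text the student supplied
    if unsure_detail:
        return f"[UNCERTAIN] {question}"
    return question


def should_request_text(basis: Basis) -> bool:
    """Ask for the text whenever predictions come from memory alone."""
    return basis is not Basis.TEXT


print(label_question("What did the dissent argue?", Basis.NAME_KNOWN, unsure_detail=True))
# [UNCERTAIN] What did the dissent argue?
```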

## Load context

- `~/.claude/plugins/config/claude-for-legal/law-student/CLAUDE.md` → current classes, professors, learning style
- User-provided: case name / case text / casebook pages / reading list

## Workflow

### Step 1: Identify the reading + professor

- Case name and citation
- Professor (from the `~/.claude/plugins/config/claude-for-legal/law-student/CLAUDE.md` class list; tone and focus vary by professor)
- Class / subject area
- Where this case falls in the syllabus (for context — is this the first case on the topic, a narrowing case, a counterexample?)

### Step 2: Predict the questions

Professors cold-call in recurring patterns. Predict across these categories:

**Facts-level (warm-up):**
- Who are the parties? What happened? Procedural posture?
- What did the trial court do? The appellate court below?
- Why is this in the casebook? What subject is it illustrating?

**Holding / rule:**
- What's the holding? One sentence.
- What's the rule that comes out of this case — the portable takeaway?
- How would you phrase the rule if it were in your outline?

**Reasoning:**
- Why did the court decide this way?
- What arguments did the court reject?
- Was there a dissent? What did it argue?

**Application / hypos:**
- What if [fact X] were different — same outcome?
- How does this case compare to [prior case in the syllabus]?
- What's the limiting principle? Where does this rule stop?

**Policy / theory:**
- What's the policy the court is protecting?
- Does this rule make sense? Alternative approaches?

**Professor-specific flavor (from ~/.claude/plugins/config/claude-for-legal/law-student/CLAUDE.md notes):**
- If the professor is known for hypo-heavy calls, weight Application/Hypo questions
- If policy-heavy, weight Policy/Theory
- If fact-heavy socratic (Socratic 101 Paper Chase style), weight Facts + Holding

Pick 6-10 questions across these categories. Rank by likelihood of being asked first (Facts usually go first, then Holding, then the harder categories).
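
Weighting and ranking are two separate passes: the professor's style decides which questions make the cut, and the category order decides when they come up. A minimal sketch, using a hypothetical question bank ordered best-first within each category and a 2x boost for favored categories (the boost value, style keys, and function name are all illustrative):

```python
from typing import Optional

# Ask-first order: Facts, then Holding, then the harder categories.
ORDER = ["facts", "holding", "reasoning", "application", "policy"]

# Hypothetical style keys mapped to the categories they favor.
BOOSTS = {
    "hypo-heavy": {"application"},
    "policy-heavy": {"policy"},
    "fact-heavy": {"facts", "holding"},
}
BOOST_WEIGHT = 2.0  # illustrative: any value above 1 shifts slots toward favored categories


def pick_questions(
    bank: dict[str, list[str]], style: Optional[str] = None, count: int = 8
) -> list[tuple[str, str]]:
    """Select `count` (category, question) pairs and return them in ask-first order."""
    if not 6 <= count <= 10:
        raise ValueError("count must be between 6 and 10")
    boosted = BOOSTS.get(style, set())
    candidates = [
        (cat, pos, question)
        for cat in ORDER
        for pos, question in enumerate(bank.get(cat, []))
    ]

    def priority(item: tuple[str, int, str]) -> tuple[float, int]:
        cat, pos, _ = item
        weight = BOOST_WEIGHT if cat in boosted else 1.0
        # Lower cost wins.
        return ((pos + 1) / weight, ORDER.index(cat))

    chosen = sorted(candidates, key=priority)[:count]
    chosen.sort(key=lambda item: (ORDER.index(item[0]), item[1]))
    return [(cat, question) for cat, _, question in chosen]


# Placeholder bank with three questions per category.
demo_bank = {cat: [f"{cat}-{i}" for i in range(3)] for cat in ORDER}
print([q for _, q in pick_questions(demo_bank, "hypo-heavy", 7)])
# ['facts-0', 'holding-0', 'reasoning-0', 'application-0', 'application-1', 'application-2', 'policy-0']
```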

### Step 3: Drill

Use the `socratic-drill` pattern:

1. Ask Question 1. Wait for answer.
2. If right + well-reasoned: acknowledge, move to Question 2.
3. If right but sloppy: don't let it slide. "You got there, but explain — why does the court's reasoning support that?"
4. If wrong: don't give the answer. Ask a narrowing question. "What facts does the court rely on?" Walk them to it.
5. If stuck: narrow further. "Before we go to the holding — what's the procedural posture?"
6. If genuinely lost: tell them to re-read the case. "This is a re-read, not a guess-your-way-through. Come back when you've read it again."
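
The steps above can be sketched as a lookup from the assessment of an answer to the next move. The move names are for illustration; the steps leave "genuinely lost" to judgment.

```python
# Hypothetical move names, one per branch of the drill.
MOVES = {
    "right": "advance",          # acknowledge, go to the next question
    "sloppy": "ask_to_explain",  # right answer, but the reasoning is missing
    "wrong": "narrow",           # ask a narrowing question
    "stuck": "narrow_further",   # back up to something more basic
    "lost": "reread",            # send the student back to the case
}


def next_move(assessment: str) -> str:
    """Return the next drill move. No branch reveals the answer."""
    return MOVES[assessment]


print(next_move("wrong"))  # narrow
print(next_move("lost"))  # reread
```

Only a right, well-reasoned answer advances. Every other branch either stays on the same question or ends in a re-read.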

### Step 4: Post-drill summary

At the end:

```markdown
# Cold-Call Prep — [case] — [date]

**Questions drilled:** [N]
**Strong:** [questions where they were confident + right]
**Shaky:** [questions where they guessed or hedged]
**Missed:** [questions where they didn't know]

## Before class tomorrow:
- [specific thing to re-check — facts they got wrong, rule they couldn't state]
- [if shaky on policy/theory: "read the dissent again — that's usually where policy questions come from"]

## Questions likely to come up in class:
- [top 3 of the 10 — the ones the professor is most likely to lead with]
```
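
Each drilled question should land in exactly one of Strong, Shaky, or Missed. A minimal sketch of how the top block of the template could be filled in, using a hypothetical `Result` record:

```python
from dataclasses import dataclass


@dataclass
class Result:
    """Hypothetical record of one drilled question."""
    question: str
    correct: bool  # the student reached the right answer
    hedged: bool   # the student guessed or hedged along the way


def bucket(result: Result) -> str:
    """Assign exactly one bucket. A guessed or hedged answer is Shaky."""
    if result.hedged:
        return "Shaky"
    return "Strong" if result.correct else "Missed"


def summary_lines(results: list[Result]) -> list[str]:
    """Build the count line and the three bucket lines of the summary."""
    groups: dict[str, list[str]] = {"Strong": [], "Shaky": [], "Missed": []}
    for result in results:
        groups[bucket(result)].append(result.question)
    lines = [f"**Questions drilled:** {len(results)}"]
    lines += [f"**{name}:** {'; '.join(qs) or 'none'}" for name, qs in groups.items()]
    return lines


demo = [Result("Procedural posture", True, False), Result("Holding", True, True)]
print("\n".join(summary_lines(demo)))
```

The Shaky and Missed lists are the natural source for the re-check items under "Before class tomorrow."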

## Integration

- **case-brief:** if the student hasn't briefed the case yet, offer to run `/law-student:case-brief` before cold-call prep. A brief is a cold-call prep tool too.
- **socratic-drill:** if prep surfaces a weak spot in the subject (not just this case), follow with `/law-student:socratic-drill [subject]`.
- **flashcards:** if the case's rule is one the student should memorize, offer to add to the flashcard deck.

## What this skill does not do

- **Be the professor.** The actual cold-call can go anywhere. This skill predicts patterns; professors surprise.
- **Replace reading the case.** If you haven't read it, the skill can't help you — questions require text you've absorbed.
- **Give you the case's holding without asking you first.** Drill-me pattern: I ask, you answer.
- **Predict jurisdiction-specific niche questions.** If the professor has known hobby horses, capture them in ~/.claude/plugins/config/claude-for-legal/law-student/CLAUDE.md class notes and the skill can weight accordingly; otherwise, it works from general patterns.
