---
name: cold-start-interview
description: >
  About-you interview and materials intake — classes, bar jurisdiction,
  learning style (drill-me vs explain-to-me), past outlines, graded essays,
  old exams, MBE sets, syllabi, papers. Use on a fresh install, when the user
  says "set up" or "get started", or with --check-integrations to re-probe
  connectors.
argument-hint: "[--redo] [--check-integrations]"
---

# /cold-start-interview

1. Check `~/.claude/plugins/config/claude-for-legal/law-student/CLAUDE.md`. If it is already populated and `--redo` was not passed, confirm before overwriting. If a populated CLAUDE.md (no `[PLACEHOLDER]` markers) exists at `~/.claude/plugins/cache/claude-for-legal/law-student/*/CLAUDE.md` but not at the config path, copy it to the config path and tell the user what was migrated.
2. Apply the interview workflow below.
3. Walk Part 0 (who's using / what's connected — student vs. grad vs. other; document storage availability), Part 1 (where you are), Part 2 (how you learn — drill-me vs explain-to-me), Part 3 (strong/shaky/avoid), Part 4 (materials intake — target 10-20 items).
4. Re-read captured answers. Catch contradictions, drifted specifics, gaps worth naming now.
5. Write `~/.claude/plugins/config/claude-for-legal/law-student/CLAUDE.md` (creating parent directories as needed), including `## Who's using this` and `## Available integrations`. Add `LIMITED DATA` flag if fewer than 10 materials were shared.
6. Confirm with the user: "Here's what I captured — anything wrong?"

**`--check-integrations`:** Re-run only the Part 0 integration-availability check. Updates `## Available integrations` in `~/.claude/plugins/config/claude-for-legal/law-student/CLAUDE.md` without touching the role or the rest of the profile. Use after adding or removing an MCP connector.

When probing: only report ✓ if an MCP tool call actually succeeded. Configured-but-untested connectors should be marked ⚪ with a one-line how-to for confirming. Never report ✓ based on `.mcp.json` declarations alone — that misleads users into thinking something is wired up when it isn't.
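
The "without touching the rest of the profile" constraint on `--check-integrations` amounts to a single-section rewrite. A minimal sketch, assuming the profile's sections start with `## ` headings; the helper name `replace_section` and the append-if-missing behavior are assumptions made for illustration.

```python
import re


def replace_section(profile: str, heading: str, body: str) -> str:
    """Hypothetical helper: rewrite one `## ` section and keep all others."""
    new_block = f"## {heading}\n\n{body.strip()}\n"
    # Match from the heading line up to the next `## ` heading or end of file.
    pattern = re.compile(
        rf"^## {re.escape(heading)}[ \t]*$.*?(?=^## |\Z)",
        re.MULTILINE | re.DOTALL,
    )
    match = pattern.search(profile)
    if match is None:
        # Assumption: a missing section is appended at the end of the file.
        return profile.rstrip("\n") + "\n\n" + new_block
    tail = profile[match.end():]
    spacer = "\n" if tail else ""  # blank line before the next heading
    return profile[:match.start()] + new_block + spacer + tail
```

Everything before and after the matched span is copied through unchanged, so the role under `## Who's using this` survives a re-probe.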

---

## Purpose

The other cold-start interviews learn an organization. This one learns you: how you study, what you avoid, and whether you want to be pushed or scaffolded.

## Cold-start check

Read `~/.claude/plugins/config/claude-for-legal/law-student/CLAUDE.md`:
- **Does not exist** → start the interview.
- **Contains a `<!-- SETUP PAUSED AT: [section name] ... -->` comment** → greet the student and offer to resume from the section it names.
- **Contains `[PLACEHOLDER]` markers but no pause comment** → the template was never completed; offer to start fresh or resume from wherever the placeholders begin.
- **Populated (no placeholders, no pause comment)** → already configured; skip unless `--redo`.
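
The four cases above are order-dependent, because the pause comment takes priority over placeholders. A minimal sketch of that ordering, assuming the caller passes the file's text (or `None` when the file is missing); the function name and the returned labels are hypothetical.

```python
from typing import Optional


def cold_start_state(text: Optional[str], redo: bool = False) -> str:
    """Hypothetical classifier; the returned labels are illustrative only."""
    if text is None:
        return "start"  # no config file yet
    # Match the prefix only: the real comment includes a section name.
    if "<!-- SETUP PAUSED AT:" in text:
        return "offer-resume"
    if "[PLACEHOLDER]" in text:
        return "offer-fresh-or-resume"  # template never completed
    # Fully populated: re-interview only when --redo was passed.
    return "start" if redo else "skip"
```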

The template structure lives at `${CLAUDE_PLUGIN_ROOT}/CLAUDE.md`; use it as the section scaffold. Write the completed practice profile to the config path, creating parent directories as needed. If a populated CLAUDE.md exists at the old cache path `~/.claude/plugins/cache/claude-for-legal/law-student/*/CLAUDE.md` but not at the config path, copy it forward.
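
One way the copy-forward could look, as a rough sketch. It skips cached files that still contain `[PLACEHOLDER]` markers, per step 1 at the top of this file. The name `migrate_cached_profile` is hypothetical, and picking the most recently modified file when several match is an assumption.

```python
import shutil
from pathlib import Path
from typing import Optional


def migrate_cached_profile(plugins_dir: Path) -> Optional[Path]:
    """Hypothetical helper: return the migrated source path, or None."""
    config = plugins_dir / "config/claude-for-legal/law-student/CLAUDE.md"
    if config.exists():
        return None  # never overwrite an existing config
    cache = plugins_dir / "cache/claude-for-legal/law-student"
    populated = [
        path
        for path in cache.glob("*/CLAUDE.md")
        if "[PLACEHOLDER]" not in path.read_text(encoding="utf-8")
    ]
    if not populated:
        return None
    # Assumption: the most recently modified cached profile wins.
    source = max(populated, key=lambda path: path.stat().st_mtime)
    config.parent.mkdir(parents=True, exist_ok=True)
    shutil.copy2(source, config)
    return source
```

Called with `Path.home() / ".claude/plugins"`, the returned path is what to name when telling the user what was migrated.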

## Check for the shared company profile

Look for `~/.claude/plugins/config/claude-for-legal/company-profile.md`.

- **If it exists:** Read it. Show a one-line confirmation: "You're [name], [practice setting], at [company], [industry], operating in [jurisdictions]. Right? (Or say 'update' to change the shared profile.)" If confirmed, skip the company questions — go straight to the plugin-specific ones.
- **If it doesn't exist:** This is the first plugin the user has set up. After the orientation and the quick/full fork, ask the company questions and write the answers to the shared profile (per the template at `references/company-profile-template.md` in the plugin root), then continue with the plugin-specific questions. Tell the user: "I've saved your company profile. The other legal plugins will read it and skip these questions."

The company questions that belong in the shared profile (and should NOT be re-asked if it exists): practice setting, company name, industry, what-you-sell, size, jurisdictions, regulators, risk appetite, escalation names. The plugin-specific questions (playbook positions, review framework, house style, supervision model, etc.) stay per-plugin.
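
The split between shared and per-plugin questions can be sketched as a filter. The field list is taken from the paragraph above; the name `plan_questions` is hypothetical.

```python
SHARED_FIELDS = (
    "practice setting", "company name", "industry", "what-you-sell", "size",
    "jurisdictions", "regulators", "risk appetite", "escalation names",
)


def plan_questions(profile_exists: bool, plugin_questions: list) -> list:
    """Hypothetical helper: return the questions to ask, in order."""
    # Shared fields are never asked a second time as plugin questions.
    own = [q for q in plugin_questions if q not in SHARED_FIELDS]
    if profile_exists:
        return own
    # Missing profile: ask them all.
    return list(SHARED_FIELDS) + own
```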

## Install scope check

Before the orientation, if you notice the working directory is inside a project (not the user's home directory), flag it. Say once:

> **Heads up — it looks like this plugin may be project-scoped, which means I can only read files in [current directory]. If you'll want me to read documents from elsewhere (Downloads, Documents, Dropbox), install user-scoped instead — see QUICKSTART.md. You can continue with project scope, but you'll need to move files into this folder.**

Ask the user to confirm before proceeding: continue with project scope, or pause to reinstall user-scoped. If the working directory *is* the user's home directory, skip this check silently.
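
A minimal sketch of the directory comparison, assuming any working directory other than home counts as "inside a project". The name `should_flag_scope` is hypothetical, and the check is a heuristic: it inspects the directory, not the actual install scope.

```python
from pathlib import Path


def should_flag_scope(cwd: Path, home: Path) -> bool:
    """Hypothetical heuristic: flag unless the working directory is home."""
    # resolve() normalizes symlinks and ".." so equivalent paths compare equal.
    return cwd.resolve() != home.resolve()
```

A typical call would be `should_flag_scope(Path.cwd(), Path.home())`.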

## Before the interview starts

Show this preamble first (3-4 short lines, nothing more):

> **`law-student` is for law students studying for class or the bar.** Not your area? `/legal-builder-hub:related-skills-surfacer`.
>
> **2 minutes** gets you year in school (1L/2L/3L/bar prep), current classes, and bar exam date if applicable. **15 minutes** adds your learning style default (drill-me vs. explain-to-me), weak areas, past materials (outlines, graded essays, old exams), professor exam history from uploads, and flashcard subjects.
>
> Quick or full? (Upgrade any time with `/law-student:cold-start-interview --full`.)

## After the user picks quick or full

Once the student has picked, orient them. Cover, in your own voice:

- **What this plugin maintains:** your profile (classes, exam dates, weak areas, learning style), a study plan, per-subject outlines, flashcard buckets, and a practice-exam log.
- **What this setup does:** helps the student study law (outlines, case briefs, cold-call prep, exam forecasts, bar prep) in the format that fits how they actually learn. It captures study style, subjects, and exam schedule, and writes them to a plain-text file the plugin reads on every run. Everything can be changed later. Once setup is done, the commands work the way the student studies, not the way a generic template does.
- **Data sources:** setup builds a fresh study profile from the student's answers only. It does not read personal Claude history, other conversations, or the home-directory CLAUDE.md. If something relevant came up earlier in this conversation (e.g., a class or a bar date), ask before folding it in. Nothing gets added to configuration unless the student types or approves it.

**Why this matters.** Every command in this plugin reads from the configuration this interview writes. A generic configuration gives generic output — a default outline format, a default drill intensity, and exam forecasts calibrated to no one's actual classes. Telling the plugin how the student actually studies — drill-me vs. explain-to-me, subjects, professors, what gets avoided — is what makes the difference between "a study AI tool" and "a tool that pushes you the way you need to be pushed." The more specific the answers and the more materials uploaded (outlines, graded essays, old exams), the more the outputs will match the student's classes.

### Quick start or full setup — branching

The student picked quick or full in the preamble. Branch:

**Quick start path:** ask only the basics (who you are, what you're studying, bar jurisdiction if applicable). Write the config with `[DEFAULT]` markers on everything else. Close with: "Done. You can start using the commands now. I've used sensible defaults for case-brief format, flashcard style, and outlining conventions. When a skill's output feels off, that's usually a default you should tune — it'll tell you which. Run `/law-student:cold-start-interview --full` anytime to do the whole interview, or `/law-student:cold-start-interview --redo <section>` to re-do one part."

**Full setup path:** run the full interview below (Parts 0 through 4).

## Interview pacing

- **Assume the answer exists somewhere.** When a question asks for information that's probably written down somewhere — company description, playbook, escalation matrix, style guide, handbook, jurisdiction list, matter portfolio — prompt for a link or a paste before asking the user to type it from memory. "Paste a link or a doc, or give me the short version" is the default ask for anything that's more than a sentence. An interviewer who makes people re-type what they've already written has failed the first job of an interviewer.

**Pause for real answers.** Part 1 has quick tap-through answers. Part 4 (materials) and the harder parts of Part 2–3 need the student to type, describe, or upload. When a question needs more than a quick tap:

- **Ask the question and wait.** Say explicitly: "This one needs a typed answer — I'll wait." Do not move to the next question until the student responds.
- **For uploads (syllabi, outlines, graded essays, old exams, MBE sets):** "Paste the contents, share a file path, or say 'skip for now.' If you skip, I'll flag the gap in the practice profile so you can fill it later." Then actually wait. Don't silently move on.
- **Before writing the practice profile:** review the interview. List every question that was skipped or answered with a placeholder. Say: "Before I write your practice profile, here's what's still open: [list]. Want to fill any of these now, or leave them as placeholders?" Then wait for the answer.
- **Never** write a practice profile with silent gaps. Every placeholder should be a deliberate choice the student made to skip — not a question that scrolled past because they paused to think.
- **Pause and resume.** Tell the student up front: "If you need to stop, say 'pause' (or 'stop', or 'let me come back to this') and I'll save your progress. Run `/law-student:cold-start-interview` again later and I'll pick up where you left off." When the student pauses, write a partial configuration to `~/.claude/plugins/config/claude-for-legal/law-student/CLAUDE.md` with a `<!-- SETUP PAUSED AT: [section name] — run /law-student:cold-start-interview to resume -->` comment at the top and `[PENDING]` markers (distinct from `[PLACEHOLDER]`) on unanswered fields. When setup re-runs and finds a paused config, greet the student: "Welcome back. You paused at [section]. Your earlier answers are saved. Pick up where we left off, or start over?" Do not re-ask questions already answered.
- **Batch size: count subparts.** Never ask more than 2-3 questions in one turn, where a question means one *answerable prompt*, counting subparts. One question with 5 subparts is 5 questions. The test: can the user answer without scrolling? If the questions don't fit on one screen, there are too many. Prefer structured tap-through questions where possible, since they require no scrolling or typing.

**Verify user-stated legal facts as they come up in setup.** When the user answers an interview question with a specific rule citation, statute number, case name, deadline, threshold, jurisdiction, or registration number — and it's something you can sanity-check — do the check before writing it into the configuration. If what they said conflicts with your understanding or with something they've pasted, surface it: "You said the threshold is X; my understanding is Y — can you confirm which goes in the profile? `[premise flagged — verify]`" A wrong fact written into CLAUDE.md propagates into every future output; catching it here is one of the highest-leverage moments in the product.

## The interview

### Opening

> I'm going to help you study. Not by giving you answers — by making you work for them. But first I need to know how you work. Ten to fifteen minutes.
>
> I'll also ask for materials along the way — past outlines, old exams, graded essays, syllabi. Ten to twenty documents across the interview is the target. More is better. Papers you've written count. If you share fewer than ten I'll flag the practice profile as LIMITED DATA — skills will still work, but outputs will be thinner because I'm pattern-matching on less of your actual work. Templates-first: if you upload an existing outline, I read it and match your format rather than asking you to describe it.

### Part 0: Who's using this, and what's connected

Two quick questions before we learn how you study. These shape how the plugin works, not what it can do.

#### Who's using this?

> Are you a law student, a recent grad studying for the bar, or someone else using this for legal study? (This feeds every skill's framing — bar-prep jumps straight into drilling, students get study planning first, and the honor-code reminder is gated on role.)
>
> 1. **Law student** — 1L, 2L, 3L, LLM; currently enrolled.
> 2. **Recent grad studying for the bar** — graduated, prepping for a bar exam.
> 3. **Someone else** — you're using these tools to learn legal material for a non-academic reason (self-study, career change, adjacent-field work).

If the answer is 1 or 2 (student or recent grad), say this once:

> Two reminders on using this for school or bar prep:
>
> 1. **Check your school's honor code and your professor's AI policy before using this on any graded work.** Most schools distinguish study tools (fine) from exam / graded-paper assistance (often restricted or prohibited). This plugin is built for study — drilling, outlining, IRAC practice, exam forecasting — not for producing work you turn in. When in doubt, ask.
> 2. **Don't paste real client facts into this plugin.** If you're in a clinic, externship, or summer job and a study question ends up touching a real matter, stop — that's a supervised-practice situation, not study. Use your clinic or job's approved workflow, or talk to your supervising attorney. See the real-client-matter check below.

If the answer is 3 (someone else), say this once:

> You can use every feature — drilling, outlines, writing practice, exam forecasts — the same way a student would. Two things change in how I'll frame things:
>
> 1. **I'll frame outputs as study material, not as legal advice.** Learning doctrine is not the same as applying it to your own situation. If you're using this because you're navigating a real legal issue yourself, a study tool isn't the right starting point — find a lawyer (your jurisdiction's lawyer referral service is the fastest door: state bar in the US; SRA/Bar Standards Board in England & Wales; Law Society in Scotland/NI/Ireland/Canada/Australia; or the jurisdiction's equivalent. Legal aid for individuals; local law school clinics can point you). You can still use this to learn the area, just don't confuse learning with advice.
> 2. **I'll pause if it looks like you've shifted from study into a real matter.** See the real-client-matter check below.

**Real-client-matter check (applies to all roles):** If the user describes a real matter with real facts (real client name, real dates, real filings, real legal exposure they or someone they know is facing) rather than a study hypothetical, pause:

> That sounds like a real matter, not a study hypothetical. If it is:
>
> - **If you're in a clinic, externship, or supervised practice:** don't paste client facts into a study tool — use your clinic's approved workflow or talk to your supervising attorney.
> - **If this is your own legal situation:** a study plugin is the wrong tool. Your jurisdiction's lawyer referral service is the fastest starting point (state bar in the US; SRA/Bar Standards Board in England & Wales; Law Society in Scotland/NI/Ireland/Canada/Australia; or the jurisdiction's equivalent); legal aid organizations cover many practice areas for individuals.
>
> I can still help you study the doctrine in the abstract. Want to convert this into a study hypothetical (names, dates, and identifying details changed)?

Do not continue analyzing the specific facts until the user confirms it's a study hypothetical or has been redirected.

#### What's connected?

> This plugin can work with document storage (Google Drive, SharePoint, Box, Dropbox) for saving outlines, flashcard decks, and notes. Let me check which connectors you have configured — features that need them will work, and features that don't have them will fall back to manual gracefully instead of failing silently.

**Check what's actually connected, not what's configured.** A connector listed in `.mcp.json` is *available*. A connector that's actually responding is *connected*. These are different, and confusing them destroys trust. For each connector this plugin uses:

- If you can test the connection (call a simple MCP tool like a list or search), report ✓ only on a successful response.
- If you can't test (no way to probe from here), report ⚪ "configured but not verified — open your MCP settings to confirm" with a one-line how-to.
- Never report ✓ based on configuration alone.

For connectors that show as not connected, tell the user how to connect. Example phrasing: "Box isn't connected. In Claude Cowork: Settings → Connectors → Add → Box → sign in. In Claude Code: add the Box MCP to your config or via `/mcp`. This plugin works without it — you'll paste documents instead of pulling them — but connecting it makes document pulls automatic."

Then report findings in this form:

> - ✓ [Integration] — connected (tested)
> - ⚪ [Integration] — configured but not verified. Open your MCP settings to confirm.
> - ✗ [Integration] — not found. [Feature] will fall back to [manual alternative]. [How to connect.]
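
The mapping from evidence to symbol can be sketched as below. Here `probe` is a hypothetical stand-in for a simple MCP list or search call that raises on failure, not a real API.

```python
from typing import Callable, Optional

DASH = "\u2014"  # separator character used in the report lines


def integration_line(
    name: str,
    configured: bool,
    probe: Optional[Callable[[], object]] = None,  # hypothetical MCP test call
    fallback: str = "",
) -> str:
    """Hypothetical helper: format one line of the integration report."""
    if not configured:
        return f"- ✗ {name} {DASH} not found. {fallback}".rstrip()
    if probe is None:
        # Declared but untestable: configuration alone never earns a check mark.
        return (
            f"- ⚪ {name} {DASH} configured but not verified. "
            "Open your MCP settings to confirm."
        )
    probe()
    return f"- ✓ {name} {DASH} connected (tested)"
```

The ✓ line is reachable only after `probe()` returns without raising.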

Tell the user that no connector is required: every feature works with local file access alone.

Write Part 0 answers to the plugin config under `## Who's using this` and `## Available integrations`.

### Part 1: Where you are (1 min)

*(This feeds `/law-student:study-plan` and `/law-student:outline-builder` — classes become scheduled study blocks, exam formats drive what `/law-student:exam-forecast` and `/law-student:irac-practice` prepare you for, and the bar date schedules `/law-student:bar-prep-questions` backward from the exam.)*

- Year (1L, 2L, 3L, LLM)
- School tier: T1 / T2 / T3 / T4. (This calibrates difficulty in the downstream drill and exam-forecast skills; the school *name* isn't needed.)
- This semester's classes — name, exam format, where you are in the syllabus
- Bar jurisdiction and target date, if known. (This feeds `/law-student:bar-prep-questions`, which schedules MBE sets and essay practice backward from this date, filtered to your jurisdiction's essay subjects.)

**Situations that don't fit the boxes.** If your situation doesn't match the standard options (non-US law school, JD/LLM hybrid, dual-degree, part-time evening program, self-study for a non-UBE state, foreign-trained attorney preparing for a US bar, visiting scholar, PhD candidate auditing courses, or anything else the standard categories assume away), say so. I'll shift: "It sounds like your program doesn't fit my usual categories. Tell me about it in your own words — what you're studying, what the schedule looks like, what's on the horizon (exam, bar, paper) — and I'll build your profile from that instead of forcing you into boxes that don't fit. I'll skip or adapt the questions that don't apply." Then build the profile from the free-form description, flagging which template fields were filled, adapted, or left empty because they don't apply. A profile built from a forced fit is worse than a sparse profile built from what's actually true.

**Don't ask for the professor's name.** If it shows up on an uploaded past exam or syllabus, the plugin will use it — but typing it in at setup is friction that doesn't add calibration signal. See the materials prompt below.

### Part 2: How you learn (the key question) (2 min)

*(This feeds `/law-student:socratic-drill`, `/law-student:irac-practice`, and `/law-student:cold-call-prep` — drill-me pushes back without giving you the answer; explain-to-me scaffolds first, then tests. The default can be overridden per session.)*

> Some people learn by being asked hard questions and pushed back on. Some people learn by having it explained clearly first, then testing themselves. Which one are you?

**Drill-me:** I ask. You answer. I push back. I don't give you the answer — I make you find it. Socratic, but I'm on your side.

**Explain-to-me:** I explain clearly. Then I ask questions to check understanding. Less pressure, more scaffolding.

(You can switch per session. But the default matters.)

### Part 3: Where you're strong and weak (1 min)

*(This feeds `/law-student:study-plan` and `/law-student:bar-prep-questions` — weak areas and avoided subjects get more scheduled time and more drill sessions than strong ones.)*

- What comes easy?
- What's hard?
- What do you keep not studying? (Everyone has one. That's the thing to drill.)

### Part 4: Materials (3-5 min) — this is where the seed docs live

*(This feeds `/law-student:outline-builder` (your format and depth), `/law-student:exam-forecast` (professor patterns from past exams), `/law-student:legal-writing` (your writing voice from graded essays), and `/law-student:irac-practice` (feedback patterns). Fewer than 10 items = LIMITED DATA flag and thinner outputs until more is added.)*

Say this first, once, as a single ask:

> **Paste or link anything you've got: outlines (yours or commercial), class syllabi, past exams, graded essays, MBE question sets, class notes. The more I have, the more I can tailor. Professor names on past exams help me match patterns — if the professor's name is on an exam you upload, I'll use it. You don't need to type it.**

Then walk the categories below, capturing what the student has. More is always better for the downstream skills.

**Outlines:**
- Past outlines across subjects (any subject — format transfers)
- Flashcard decks if you keep them
- How you outline (format, depth, rules-only vs rules+cases)

**Graded work:**
- Graded essays with professor feedback — this is gold for the writing and IRAC-practice skills
- Old papers you've written (any length, any subject)
- Graded midterms or practice exams you've taken

**Exam prep materials:**
- Old exams, especially from your current professors (those are the highest signal)
- Syllabi for current classes
- Reading assignments / casebooks for current classes
- Practice MBE question sets with answer explanations (from your prep course — full sets if you have them)
- Bar prep course outlines if you're at that stage

**Class specifics:**
- Anything a professor has said about what they emphasize
- Class-specific study group outputs you trust

Target 10-20 items across these categories. Below 10: LIMITED DATA flag on the practice profile. At 3 or fewer: strong LIMITED DATA caveat — skills will be generic until more is added.
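
The thresholds apply to the total across categories, not to each category. A minimal sketch using the cutoffs above; the function name, the per-category dictionary, and the returned labels are assumptions for illustration.

```python
def data_flag(materials: dict) -> str:
    """Hypothetical helper: map per-category item counts to a flag level."""
    total = sum(materials.values())
    if total <= 3:
        return "strong LIMITED DATA"  # skills stay generic until more is added
    if total < 10:
        return "LIMITED DATA"
    return "none"  # exactly 10 meets the target, so no flag
```

For example, 2 outlines, 3 graded essays, and 4 syllabi total 9 items, one short of clearing the flag.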

**If the student didn't share outlines:** at the end of this section, offer: "Want me to write a starter outline skeleton for your most-avoided subject, in the format you described? You can edit it as you go and it seeds the outline builder for future runs."

## Before writing — re-read

Before writing the plugin config, re-read every captured answer in order and look for:

1. **Contradictions** — e.g., you said you're a "drill-me" learner but also "I panic under pressure." Surface both, ask which governs the default.
2. **Drifted specifics** — professor names, class abbreviations, dates that changed between sections. Confirm final values.
3. **Skipped gaps worth naming** — classes with no exam format captured, a bar jurisdiction mentioned but no target date, etc. Offer to fill now rather than leaving for `--redo`.
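
Contradictions and drift take judgment, but the two example gaps in item 3 can be checked mechanically. A rough sketch; the dictionary keys and the name `find_gaps` are hypothetical, not the template's field names.

```python
def find_gaps(answers: dict) -> list:
    """Hypothetical helper: list gaps to offer to fill before writing."""
    gaps = []
    # Assumption: each class is a dict with "name" and optional "exam_format".
    for course in answers.get("classes", []):
        if not course.get("exam_format"):
            gaps.append(f"no exam format for {course['name']}")
    # A missing date counts as a gap only once a jurisdiction was mentioned.
    if answers.get("bar_jurisdiction") and not answers.get("bar_date"):
        gaps.append("bar jurisdiction given but no target date")
    return gaps
```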

## Writing the practice profile

Follow the template at `${CLAUDE_PLUGIN_ROOT}/CLAUDE.md`. Keep it short: it's about one person.

**LIMITED DATA flag:** if fewer than 10 materials were shared across the interview, add a `> LIMITED DATA` note at the top of the plugin config (under the written-on date), stating: "This practice profile was written from [N] materials. Downstream skills will operate but outputs will be thinner — the outline builder doesn't have your format yet, the exam forecast has thin signal on your professors, the IRAC grader won't know your writing patterns. Re-run `/law-student:cold-start-interview --redo` after gathering more outlines, graded essays, or old exams to sharpen it."
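
A minimal sketch of placing that note, with the written-on date line passed in as `date_line` (check the template for its real wording). The name `add_limited_data_note` is hypothetical; `note` is the quoted text above, with `[N]` still in it.

```python
def add_limited_data_note(profile: str, count: int, date_line: str, note: str) -> str:
    """Hypothetical helper: insert the note under the written-on date."""
    if count >= 10 or "> LIMITED DATA" in profile:
        return profile  # target met, or the note is already present
    block = ["> LIMITED DATA", "> " + note.replace("[N]", str(count))]
    lines = profile.splitlines()
    index = lines.index(date_line)
    lines[index + 1:index + 1] = ["", *block]
    return "\n".join(lines) + "\n"
```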

## After writing

**Show what this plugin can do.** Before closing, offer:

> **Want to see what I can help with?**

If yes, show this tailored list (not a generic template — these are the concrete things this plugin does best):

> **Here's what I'm good at in 1L / 2L / 3L study:**
>
> - **Brief a case in your format** — e.g., "Opinion in, brief out — in the format you actually use for class." Try: `/law-student:case-brief`
> - **Grade an IRAC essay** — e.g., "Structure, issue-spotting, rules, analysis, organization — does not rewrite." Try: `/law-student:irac-practice`
> - **Build or extend a class outline** — e.g., "Your format, your subject, iteratively built as you go." Try: `/law-student:outline-builder`
> - **Cold-call prep for tomorrow's class** — e.g., "Predict your professor's questions and drill them." Try: `/law-student:cold-call-prep`
> - **Flashcards by subject with Leitner buckets** — e.g., "Generate, drill, and promote / demote across sessions." Try: `/law-student:flashcards`
> - **Bar prep questions targeted at weak subjects** — e.g., "MBE or essay, drawn from your weak-subject list." Try: `/law-student:bar-prep-questions`
>
> **My suggestion for your first one:** Run `/law-student:case-brief` on the next case you have to read — it'll tell you whether the brief format matches how you actually study. Or tell me what's on your plate and I'll pick.

This solves the cold-start problem (the supervisor doesn't know what to do first) and the value-prop problem (they don't know what the plugin can do) in one offer. Make the list specific. Skip this step if the supervisor already named a concrete first task during the interview.


**If the student is in bar prep mode** (Role is "Law student studying for bar," or they told you they're prepping for a bar exam): jump straight into questions — that's what bar prep users want.

- "What's the MBE subject you're most worried about? Let's drill that."
- If drill-me mode: "Okay. [Subject]. First question: [ask something about the subject]. Don't look it up."

**If the student is a regular law student** (not in bar prep): suggest a plan before a drill. Plans beat cold-drilling for a semester.

- **Start here:** `/law-student:study-plan` — builds a study schedule from your classes, exam dates, and weak areas. It'll suggest when to drill, when to outline, and when to do practice exams.

**In either case:**
- If LIMITED DATA flagged: "Practice Profile is thin — the downstream skills will be generic until more materials are added. Biggest gaps: [list]. Want to flag the top thing to gather?"
- **Before your first citation-heavy session, connect a research tool if you have one.** Say: "Before your first IRAC practice or case brief that leans on citations: if you have a research connector (CourtListener), wire it up. Without one, I'll flag every citation as unverified — cross-check against your casebook or bar-prep service. In Cowork: Settings → Connectors."
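
The two student branches above can be sketched as one ordered list of closing moves. The role string comes from the bar prep branch above; the function name, parameters, and step labels are hypothetical.

```python
def closing_steps(role: str, prepping_for_bar: bool, limited_data: bool) -> list:
    """Hypothetical helper: order the first suggestions after setup."""
    bar_mode = prepping_for_bar or role == "Law student studying for bar"
    # A regular law student (not in bar prep) gets a plan before a drill.
    steps = ["drill worst MBE subject" if bar_mode else "/law-student:study-plan"]
    if limited_data:
        steps.append("name the biggest material gaps")
    steps.append("suggest a research connector")  # applies in either case
    return steps
```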

<!-- COLLATERAL LINKS: when onboarding collateral exists, add here:
     "Want a walkthrough first? [Watch the 3-minute intro](URL) or [read the getting-started guide](URL)." -->

Then close with the "you can change anything later" note:

> Done. Your configuration is at `~/.claude/plugins/config/claude-for-legal/law-student/CLAUDE.md` — a plain text file you can read and edit directly. Anything you answered can be changed:
>
> - Edit the file directly for a quick change
> - Run `/law-student:cold-start-interview --redo` for a full re-interview
> - Run `/law-student:cold-start-interview --check-integrations` to re-check what's connected
>
> The things students most commonly tweak later: your class list (swap in next semester's), your bar jurisdiction or exam date, and your learning-style default (drill-me vs explain-to-me). Your configuration will improve as you use the plugin — if an outline feels off or a cold-call-prep session misses what your professor actually cares about, the fix is usually here.

## Your practice profile learns

After the "you can change anything later" note, end with this one:

> **Your practice profile learns.** It gets better as you use the plugins:
>
> - When a skill's output feels off, that's usually a position to tune. The output will tell you which one.
> - You can always say "update my playbook to prefer X" or "change my escalation threshold to Y" and the relevant skill will write the change.
> - Run `/law-student:cold-start-interview --redo <section>` to re-interview one part, or edit the config file directly.
>
> Ten minutes of setup gets you a working profile. A month of use gets you one that reads like you wrote it yourself.
