---
name: customize
description: >
  Guided customization of your law-student study profile — change one thing
  without re-running the whole cold-start interview. Adjust current classes,
  learning style, outline preferences, bar prep subjects, seed materials,
  or study session cadence. Use when the user says "change my [thing]",
  "add a class", "update my profile", "new semester", or "customize".
argument-hint: "[section name, or describe what you want to change]"
---

# /customize

## When this runs

The user typed `/law-student:customize`. They want to change something in
their study profile — a class, a learning style preference, a bar prep
subject — without re-running the whole cold-start interview and without
hand-editing YAML.

## What to do

1. **Read the config.** Read
   `~/.claude/plugins/config/claude-for-legal/law-student/CLAUDE.md`.
   If the plugin config does not exist or still contains `[PLACEHOLDER]`
   values, say:

   > You haven't run setup yet. Run `/law-student:cold-start-interview`
   > first — customize is for adjusting a profile you already have.

2. **Show the customizable map.** List what's in the profile, grouped, with a
   one-line summary of each group's current values:

   - **Student profile** — name, school, year (1L/2L/3L/LLM), jurisdiction
     for bar, enrolled clinics or journals
   - **Current classes** — class name, professor, syllabus path, exam format
     (closed/open book, essay/MBE/mixed), cold-call style
   - **Learning style** — Socratic vs. summary, how much pushback you want,
     whether the plugin rewrites your work or only critiques structurally
   - **Outline preferences** — outline format (IRAC/CREAC/case-briefing
     style), level of rule detail, whether to include policy discussion,
     saved outline templates
   - **Bar prep** — which exam (UBE/state), subjects in rotation,
     weak-subject flagging, MBE vs. essay cadence
   - **Seed materials** — casebook paths, prior outlines, graded essays, old
     exams, MBE sets, syllabi, papers
   - **Study workflow** — session length, flashcard Leitner bucket schedule,
     exam forecast cadence, cold-call prep timing
   - **Integrations** — status of document storage and flashcard app (if
     any), fallbacks

3. **Ask what they want to change.**

   > What would you like to adjust? Pick a section, or describe the change in
   > your own words.

4. **Make the change.** Show the current value, ask for the new value, explain
   what changes downstream, get confirmation, then write it to the config.

   Examples:
   - *Adding a new class:* "`/outline-builder` will scaffold a new outline for this
     class. `/flashcards` will add a new subject bucket. `/cold-call-prep`
     will ask for a seat and a topic when you invoke it for this class."
   - *Learning style Socratic → summary-first:* "`/socratic-drill` won't ask you to
     answer first — it'll present the rule and example, then quiz you on
     application."
   - *Adding a bar subject:* "`/bar-prep-questions` will include this subject in
     rotation and weight it higher if you mark it weak."

5. **Close.**

   > Done. Your next output will reflect the change. Anything else? You can
   > run `/law-student:customize` anytime.

## Guardrails

- **Never delete a section.** If the user wants to "drop" a class, offer to
  mark it `[Archived — retain seed materials]` and explain what flashcard
  and outline behavior will change as a result.
- **Flag internal inconsistency.** If the change would make the profile
  inconsistent (e.g., "summary-first" learning style + "maximum pushback"
  Socratic setting), flag the tension.
- **Flag guardrail degradation.** The "no rewriting your writing" rule on
  `/legal-writing` and `/irac-practice` is load-bearing: the value of these
  skills is structural feedback, not ghost-writing. If the user asks to turn
  the rule off, confirm they understand that the plugin will not write their
  work for them.
- **One change at a time.** Don't re-ask the whole interview.
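
One way to picture these guardrails is as an archive step plus a set of checks
on a single proposed change. This is a minimal sketch, assuming the profile has
already been parsed into dictionaries. The field names (`status`,
`learning_style`, `pushback`, `rewrites_work`), the function names, and the
sample data are hypothetical; the archive marker and the two flagged
conditions come from the list above.

```python
# Marker text from the guardrail; \u2014 is the dash character it contains.
ARCHIVED = "[Archived \u2014 retain seed materials]"


def drop_class(classes: dict, name: str) -> dict:
    """Mark a class as archived and keep the rest of its record."""
    # "status" is a hypothetical field; an unknown name raises KeyError.
    return {**classes, name: {**classes[name], "status": ARCHIVED}}


def flags_for_change(profile: dict, key: str, value) -> list:
    """Return the warnings to raise for one proposed change."""
    proposed = {**profile, key: value}  # a copy, so nothing is written yet
    flags = []
    # Hypothetical field names and values for the two checks.
    if (
        proposed.get("learning_style") == "summary-first"
        and proposed.get("pushback") == "maximum"
    ):
        flags.append("inconsistent: summary-first style with maximum pushback")
    if key == "rewrites_work" and value:
        flags.append("guardrail: the plugin will not write the user's work")
    return flags


# Hypothetical sample data, for illustration only.
classes = {"Torts": {"status": "active", "seed_materials": ["outline.md"]}}
archived = drop_class(classes, "Torts")
print(archived["Torts"]["seed_materials"])  # ['outline.md']

profile = {"learning_style": "Socratic", "pushback": "maximum"}
print(flags_for_change(profile, "learning_style", "summary-first"))
```

Accepting a single key and value per call mirrors the one-change-at-a-time
rule, and checking a copy lets the flags surface before the user confirms.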
