---
name: exam-forecast
description: >
  Analyze past exams from the same professor to surface patterns — subject
  weighting, recurring issue-spot traps, favored hypo types, policy-vs-doctrine
  mix — and forecast likely emphases for the upcoming exam. Use when the user
  says "what's on the exam", "analyze past exams", "predict the exam", or
  shares past exams.
argument-hint: "[class name, with past exams shared or paths to them]"
---

# /exam-forecast

1. Load `~/.claude/plugins/config/claude-for-legal/law-student/CLAUDE.md` → class, professor, exam format, syllabus.
2. Apply the workflow below (summarized in items 3-7).
3. Intake past exams (PDF, paste, or paths). Confirm sample size.
4. Analyze each past exam: format, subject coverage, question style, fact-pattern density, recurring traps.
5. Cross-exam pattern analysis — what's stable, what varies.
6. Combine the patterns with the current syllabus to produce the forecast: subject weights, format, hobby horses, study emphasis.
7. Write `~/.claude/plugins/config/claude-for-legal/law-student/exam-forecasts/[class]/forecast-[YYYY-MM-DD].md`. Frame it as a weighting heuristic, not a prediction.

---

## Purpose

Every professor's exam has fingerprints. The same hypo structures recur. The same traps come back. The same subject ratios repeat. Students who have prior exams study smarter; students who don't, study harder. This skill analyzes the prior exams you have and surfaces the patterns.

Not magic. A forecast, not a prediction. The skill cannot tell you what's on the exam — it can tell you what's been on past exams and what's likely to recur based on syllabus coverage.

## Confidence discipline

- Pattern analysis (what subjects appeared, how many questions per topic, how often policy vs. rule-application): state it confidently when the exams themselves have been provided and read.
- Inference about likely emphasis on the upcoming exam: `[UNCERTAIN]` is the default; these are forecasts, not certainties. Explicitly frame it as "based on the [N] past exams you shared, [topic] appeared in [M]. Your upcoming exam may emphasize it, or the professor may rotate; use this as a weighting for review time, not a prediction."
- If only 1-2 past exams are available, say so explicitly. Any pattern inferred from a single exam is noise.
- If the professor is new (no past exams available), the skill can't forecast. Say so, and fall back to a syllabus-based "these are the subjects covered" list only.
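
These rules can be sketched as one function that picks the framing from the sample size. A minimal sketch: `frame_forecast` is a hypothetical helper, and the wording of the no-exam and thin-sample messages is an assumption.

```python
def frame_forecast(topic: str, appeared_in: int, total_exams: int) -> str:
    """Hypothetical helper: return a hedged forecast line for one topic."""
    if total_exams == 0:
        # No past exams: no forecast, syllabus only (assumed wording).
        return "No past exams available; cannot forecast. Study the syllabus topics."
    if not 0 <= appeared_in <= total_exams:
        raise ValueError("appeared_in must be between 0 and total_exams")

    noun = "exam" if total_exams == 1 else "exams"
    # [UNCERTAIN] is the default tag for any forward-looking inference.
    line = (
        f"[UNCERTAIN] Based on the {total_exams} past {noun} you shared, "
        f"{topic} appeared in {appeared_in}. Your upcoming exam may emphasize it, "
        "or the professor may rotate; use this as a weighting for review time, "
        "not a prediction."
    )
    if total_exams <= 2:
        # A 1-2 exam sample is called out explicitly (assumed wording).
        line += " Thin sample: treat any pattern here as weak."
    return line
```

The counts stay factual while the tag and closing clause carry the hedge, so the confident part and the uncertain part are never blended.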

## Load context

- `~/.claude/plugins/config/claude-for-legal/law-student/CLAUDE.md` → current classes, exam formats, syllabus if captured
- User-provided past exams (PDF, pasted text, paths)
- Optional: syllabus for the current class (for "what's been covered to date")

**If the uploaded past exams have a professor's name, use it to match patterns** (same-professor exams are the highest-signal input). **If not, match on subject and structure.** Don't ask the user to type in the professor's name — use what's in the materials. If the user volunteers it in conversation that's fine; don't prompt for it.
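
One way to picture the matching rule is as a grouping key: the professor's name when the exam shows one, subject plus structure otherwise. A minimal sketch; `PastExam`, `match_key`, and `group_exams` are hypothetical names, and case-insensitive comparison is an assumption.

```python
from collections import defaultdict
from dataclasses import dataclass
from typing import Optional


@dataclass(frozen=True)
class PastExam:  # hypothetical record
    subject: str
    structure: str  # e.g., "issue-spotter + short answers"
    professor: Optional[str] = None  # set only if it appears in the materials


def match_key(exam: PastExam) -> tuple:
    """Hypothetical helper: prefer the professor's name, else subject + structure."""
    if exam.professor:
        # Assumption: names are compared case-insensitively.
        return ("professor", exam.professor.strip().casefold())
    return ("subject+structure", exam.subject.casefold(), exam.structure.casefold())


def group_exams(exams: list) -> dict:
    """Hypothetical helper: bucket exams that share a match key."""
    groups = defaultdict(list)
    for exam in exams:
        groups[match_key(exam)].append(exam)
    return dict(groups)
```

Because `professor` defaults to `None`, a missing name selects the fallback key instead of triggering a question to the user.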

## Workflow

### Step 1: Intake

- Which class are we forecasting for?
- How many past exams from this professor are available?
- Are they from the same course, or different courses by the same professor?
- Do any of them use a different format (take-home, open-book, etc.) than your upcoming exam will?
- Do you have the syllabus for your current class?

If there are fewer than 3 past exams, flag the sample as thin; pattern inference is weaker.

If the exams span different courses, some patterns transfer (question style, policy vs. doctrine ratio); subject-specific patterns don't.
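
Both intake checks can be sketched in a few lines. The thin / moderate / strong cutoffs come from the forecast template in Step 4; the function names are the example's own.

```python
def sample_confidence(n_exams: int) -> str:
    """Hypothetical helper: map sample size to a confidence tier."""
    if n_exams <= 0:
        return "no forecast"  # no past exams: fall back to the syllabus
    if n_exams < 3:
        return "thin"
    if n_exams <= 5:
        return "moderate"
    return "strong"


def transferable_patterns(exam_course: str, current_course: str) -> set:
    """Hypothetical helper: which patterns from one past exam carry over."""
    # These transfer across courses taught by the same professor.
    patterns = {"question style", "policy vs. doctrine ratio"}
    if exam_course.casefold() == current_course.casefold():
        # Subject-specific patterns don't transfer across different courses.
        patterns |= {"subject-specific patterns"}
    return patterns
```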

### Step 2: Read each past exam

For each past exam, record:

- Format (number of questions, length, time limit, open/closed book)
- Subject coverage (which topics tested, in what proportion)
- Question style (issue-spotter, single-issue deep, policy essay, short-answer MBE-style, mix)
- Fact pattern density (fact-heavy hypos, sparse facts with doctrinal focus, or policy prompts with no facts)
- Recurring traps (e.g., professor always hides the jurisdictional issue in an otherwise-clean fact pattern; professor always asks about the exception rather than the rule)
- Policy vs. doctrine ratio
- Unusual structures (essays + MBE hybrid, moot court scenario, etc.)
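
Capturing the same fields for every exam makes the exams comparable. A minimal sketch of one possible record, assuming each exam assigns points that can be attributed to topics; `ExamRecord`, its field names, and the sample values are all hypothetical.

```python
from dataclasses import dataclass, field


@dataclass
class ExamRecord:  # hypothetical per-exam record
    questions: int
    minutes: int
    open_book: bool
    style: str
    fact_density: str
    topic_points: dict  # assumption: exam points attributed to each topic
    policy_points: float = 0  # the part of those points awarded for policy argument
    traps: list = field(default_factory=list)
    unusual: list = field(default_factory=list)

    def total_points(self) -> float:
        return sum(self.topic_points.values())

    def topic_share(self) -> dict:
        """Each topic's percentage of the exam's points."""
        total = self.total_points()
        return {t: 100 * p / total for t, p in self.topic_points.items()} if total else {}

    def policy_share(self) -> float:
        """Percentage of points for policy; the remainder is doctrine."""
        total = self.total_points()
        return 100 * self.policy_points / total if total else 0.0


# Illustrative values only, not a real exam.
example = ExamRecord(
    questions=3,
    minutes=180,
    open_book=False,
    style="one issue-spotter + two short answers",
    fact_density="fact-heavy",
    topic_points={"consideration": 60, "remedies": 90, "third-party beneficiaries": 50},
    policy_points=40,
    traps=["asks about the exception rather than the rule"],
)
```

Converting points to percentages lets a 200-point exam and a 100-point exam be averaged on the same scale.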

### Step 3: Cross-exam pattern analysis

Roll up what is stable across exams, what varies, and what is absent:

**Stable patterns (appeared in most/all past exams):**
- Subject weights (e.g., "consideration and modification account for 30% of exam points consistently")
- Question style (e.g., "always one long issue-spotter + two short-answer hypos")
- Professor hobby horses (e.g., "always tests third-party beneficiaries even when it's a minor topic in class")

**Variable patterns (appeared in some but not all):**
- Policy essays (e.g., "appeared in 2 of 4 past exams — usually when the semester covered a policy-heavy topic late")
- Open-book vs. closed-book differences
- Take-home vs. in-class differences

**Absent patterns worth noting:**
- Topics covered in class that have NEVER been tested in past exams — don't skip these, but don't weight them heavily either
- Topics tested in past exams that aren't in your current syllabus — probably not coming back
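
The roll-up amounts to counting how many exams each topic appeared in and comparing that against the syllabus. A minimal sketch, assuming "most" means a strict majority (so 2 of 4 counts as variable) and that off-syllabus topics go only in their own bucket; `classify_topics` and the bucket names are hypothetical.

```python
from collections import Counter


def classify_topics(exams: list, syllabus: set) -> dict:
    """Hypothetical helper: `exams` holds one set of tested topics per past exam."""
    # Sets ensure a topic counts at most once per exam.
    appearances = Counter(topic for exam in exams for topic in exam)
    buckets = {"stable": set(), "variable": set(), "off_syllabus": set()}

    for topic, count in appearances.items():
        if topic not in syllabus:
            buckets["off_syllabus"].add(topic)  # probably not coming back
        elif 2 * count > len(exams):
            buckets["stable"].add(topic)  # assumption: "most" = strict majority
        else:
            buckets["variable"].add(topic)

    # Covered in class, never tested: don't skip, don't over-weight.
    buckets["never_tested"] = syllabus - set(appearances)
    return buckets
```

The same counting works for question styles or recurring traps if the syllabus check is dropped.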

### Step 4: Forecast for the upcoming exam

**Header (required): the first line of the forecast, both in-chat and in the saved file.** Per the `## Outputs` section of the plugin config, every study output carries the verbatim study-notes header, and the forecast is a study output. Do not omit, rephrase, or relocate the header. It is not a disclaimer the student can ask to drop; it is the output's identity and prevents the forecast from being mistaken for a predicted exam or for legal advice:

```
STUDY NOTES — NOT LEGAL ADVICE
```
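
"Verbatim" and "first line" are both mechanical conditions, so they can be checked before the forecast is shown or saved. A minimal sketch; `has_required_header` is a hypothetical helper.

```python
# \u2014 is the dash character in the header; a hyphen in its place is not verbatim.
HEADER = "STUDY NOTES \u2014 NOT LEGAL ADVICE"


def has_required_header(forecast: str) -> bool:
    """Hypothetical check: True only if the first line is exactly the header."""
    # No stripping or case-folding, so a moved or reworded header fails.
    return forecast.splitlines()[:1] == [HEADER]
```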

Combine the pattern analysis with the current syllabus, using this template:

```markdown
STUDY NOTES — NOT LEGAL ADVICE

# Exam Forecast — [class / professor] — [date]

**Past exams analyzed:** [N]
**Sample confidence:** [thin (<3) / moderate (3-5) / strong (6+)]
**Caveats:** [e.g., "one of the past exams was an open-book final; your upcoming exam is closed-book. Pattern transfer is partial."]

---

## Subject weighting (historical)

| Topic | Past exam weight (avg) | In current syllabus? | Forecast weight |
|---|---|---|---|
| [topic 1] | [%] | [yes/partial/no] | [heavier / stable / lighter] |

## Question-style forecast

- **Format likely:** [X issue-spotters + Y short answers + Z policy, or similar]
- **Fact-pattern density:** [fact-heavy / sparse / mixed]
- **Call style:** [one broad call / multiple specific calls / bullet sub-parts]

## Professor hobby horses to watch

- [topic A] — appeared in [M of N] past exams. Weighted 3-5x its syllabus share.
- [topic B] — [pattern]
- [trap pattern] — e.g., "hides jurisdictional issue in otherwise-clean facts"

## Topics covered this semester but rarely tested

[list — don't skip, but don't over-weight]

## Study emphasis recommendation

Based on past exam patterns AND current syllabus coverage:

**Heavy:** [topics likely to anchor the exam — 40-50% of study time]
**Moderate:** [supporting topics — 30-40%]
**Sanity check:** [topics covered but historically under-represented — 10-20%, just in case]

## [UNCERTAIN — framing]

This forecast is derived from [N] past exams. Professors vary. Professors rotate. Topics that were emphasized in past years can be de-emphasized when the syllabus shifts. Treat this as a weighting heuristic for study time, not a prediction. The exam will include surprises.
```
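
The template's numbers can be derived with simple arithmetic. A minimal sketch with hypothetical function names, assuming weights are percentages, a topic missing from an exam counts as 0, and a hobby horse starts at 3x its syllabus share. The 50/35/15 split is one assumed choice inside the template's ranges; the range midpoints (45/35/15) add up to only 95%.

```python
def average_weights(exams: list) -> dict:
    """Hypothetical helper: mean percentage weight per topic across past exams."""
    topics = {topic for exam in exams for topic in exam}
    # Assumption: a topic absent from an exam contributes 0 to its average.
    return {t: sum(exam.get(t, 0) for exam in exams) / len(exams) for t in topics}


def hobby_horses(avg: dict, syllabus_share: dict, min_ratio: float = 3.0) -> dict:
    """Hypothetical helper: topics tested far beyond their syllabus share."""
    ratios = {
        topic: weight / syllabus_share[topic]
        for topic, weight in avg.items()
        if syllabus_share.get(topic, 0) > 0  # skip off-syllabus topics
    }
    # Assumption: 3x is the threshold for flagging a topic.
    return {topic: ratio for topic, ratio in ratios.items() if ratio >= min_ratio}


def study_hours(total_hours: float, split=(50, 35, 15)) -> dict:
    """Hypothetical helper: divide study time across the three tiers."""
    ranges = ((40, 50), (30, 40), (10, 20))  # from the template
    in_range = all(lo <= pct <= hi for pct, (lo, hi) in zip(split, ranges))
    if len(split) != 3 or sum(split) != 100 or not in_range:
        raise ValueError("split must total 100 and stay within each tier's range")
    tiers = ("heavy", "moderate", "sanity check")
    return {tier: total_hours * pct / 100 for tier, pct in zip(tiers, split)}
```

For example, `study_hours(40)` allots 20 hours to heavy topics, 14 to moderate topics, and 6 to the sanity check.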

### Step 5: Output location

Write to `~/.claude/plugins/config/claude-for-legal/law-student/exam-forecasts/[class]/forecast-[YYYY-MM-DD].md`. Forecasts are versioned by date: if the student gets another past exam mid-semester, re-run and add the new forecast without overwriting the earlier one.
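
A minimal sketch of the save step. The directory and filename pattern are from this skill; the helper names, the lowercase-hyphen form of `[class]`, and appending a same-day re-run to that day's file are assumptions.

```python
import re
from datetime import date
from pathlib import Path

BASE = Path("~/.claude/plugins/config/claude-for-legal/law-student/exam-forecasts")


def forecast_path(class_name: str, on: date, base: Path = BASE) -> Path:
    """Hypothetical helper: build [class]/forecast-[YYYY-MM-DD].md under `base`."""
    # Assumption: the class folder is a lowercase, hyphenated slug.
    slug = re.sub(r"[^a-z0-9]+", "-", class_name.lower()).strip("-")
    return base.expanduser() / slug / f"forecast-{on.isoformat()}.md"


def save_forecast(text: str, class_name: str, on: date, base: Path = BASE) -> Path:
    """Hypothetical helper: write the forecast without overwriting earlier ones."""
    path = forecast_path(class_name, on, base)
    path.parent.mkdir(parents=True, exist_ok=True)
    # Assumption: a same-day re-run is appended after a horizontal rule.
    separator = "\n---\n\n" if path.exists() else ""
    with path.open("a", encoding="utf-8") as handle:
        handle.write(separator + text.rstrip("\n") + "\n")
    return path
```

A re-run on a later date lands in a new file, so the folder keeps a history of how the forecast moved as the sample grew.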

## Integration

- **outline-builder:** forecast weights feed outline depth decisions; go deeper on heavy topics
- **flashcards:** generate more cards for forecast-heavy topics
- **bar-prep-questions:** not applicable; bar prep has its own forecast model, and exam-forecast is for class-specific finals
- **irac-practice:** use forecast topics as the subject areas for IRAC practice hypos
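
One way forecast weights could drive a card count (or a number of practice hypos) is proportional allocation with largest-remainder rounding, so the whole numbers still add up to the budget. A sketch only: `allocate` is hypothetical, and this method is an assumption, not how the flashcards skill is specified to work.

```python
def allocate(total: int, weights: dict) -> dict:
    """Hypothetical helper: split `total` items in proportion to positive weights."""
    weight_sum = sum(weights.values())
    quotas = {topic: total * w / weight_sum for topic, w in weights.items()}
    counts = {topic: int(q) for topic, q in quotas.items()}  # round down first

    # Assumed method (largest remainder): leftovers go to the largest fractional parts.
    leftover = total - sum(counts.values())
    by_remainder = sorted(quotas, key=lambda t: quotas[t] - counts[t], reverse=True)
    for topic in by_remainder[:leftover]:
        counts[topic] += 1
    return counts
```

A low-weight topic can round down to zero on a small budget, so check the result against the syllabus before dropping anything.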

## Close with the next-steps decision tree

End with the next-steps decision tree per CLAUDE.md `## Outputs`. Customize the options to what this skill just produced — the five default branches (draft the X, escalate, get more facts, watch and wait, something else) are a starting point, not a lock-in. The tree is the output; the lawyer picks.

## What this skill does not do

- **Predict specific questions.** Past exams show patterns; they don't show you tomorrow's prompt.
- **Work without past exams.** If you don't have prior exams from this professor, the skill can't forecast — it falls back to "here's what the syllabus covers, study that."
- **Replace studying everything on the syllabus.** Forecast is weighting, not elimination. Skipping a topic because it's historically under-represented is how students get burned.
- **Account for changes you don't know about.** If the professor has shifted focus this year (e.g., emphasized a new case in class lectures), the skill doesn't see that unless you tell it.
- **Work reliably with 1-2 past exams.** Thin sample. Flag as such.
