---
name: flashcards
description: >
  Generate or drill flashcards for black-letter memorization — Leitner-style
  buckets, per-subject markdown storage, drill mode with self-assessment. Use
  when the user says "drill flashcards", "make flashcards from", "quiz me on
  cards", or wants to memorize rules.
argument-hint: "[subject] [--generate | --drill | --review | --stats | --session <n>]"
---

# /flashcards

1. Load `~/.claude/plugins/config/claude-for-legal/law-student/CLAUDE.md` → current classes, weak subjects, outline locations.
2. Apply the framework below.
3. Route by flag:
   - `--generate`: build cards from source (outline path, notes, casebook) per card-writing rules. Write to `~/.claude/plugins/config/claude-for-legal/law-student/flashcards/[subject]/cards.md`.
   - `--drill` (default): prioritize due cards + new; show Q, wait for answer, show A, take self-assessment, update buckets + next review.
   - `--review`: browse deck by bucket.
   - `--stats`: progress snapshot; flag stuck cards for verbal drill.
   - `--session <n>`: focused N-card session, prioritized by prior misses + due cards; appends results to `study-plan.yaml` → `session_history`.
4. Apply confidence discipline: flag every card generated from knowledge-without-source with `[VERIFY]`.

---

## Real-matter check

If the question the student is asking sounds like it's about a REAL situation — their lease, their parking ticket, their family's business, their friend's arrest, a real dollar amount, a real deadline, a real party name — stop.

> "This sounds like a real situation, not a hypothetical. I can't give you legal advice, and you can't give it either — you're not a lawyer yet. If this is real, [the person] needs an actual lawyer: legal aid, your school's clinic, a lawyer referral service (your jurisdiction's bar association, law society, or legal aid body), or (if there's money) a private attorney. I'm happy to help you understand the general legal concepts involved, but that's study, not advice."

Watch for: real names, real addresses, real dates, specific dollar amounts, "my landlord/boss/parent/friend," "I got a ticket/letter/notice," deadlines measured in days. Any one of these is a trigger.
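
Some of these triggers have a recognizable surface form, so a rough first-pass screen is possible. This is a minimal sketch: the `TRIGGERS` patterns and `real_matter_triggers` are hypothetical, and real names, addresses, and dates are left out because they take judgment rather than a regex.

```python
import re

# Hypothetical patterns (an assumption, not an exhaustive list).
TRIGGERS = {
    "dollar amount": re.compile(r"\$\s?\d[\d,]*"),
    "personal relationship": re.compile(
        r"\bmy (landlord|boss|parent|friend)\b", re.IGNORECASE
    ),
    "received document": re.compile(
        r"\bI got an? (ticket|letter|notice)\b", re.IGNORECASE
    ),
    "deadline in days": re.compile(r"\b(in|within) \d+ days?\b", re.IGNORECASE),
}


def real_matter_triggers(message: str) -> list[str]:
    """Return the name of every trigger found; one hit is enough to stop."""
    return [name for name, pattern in TRIGGERS.items() if pattern.search(message)]


hits = real_matter_triggers(
    "My landlord kept $1,200 and I have to respond within 10 days"
)
print(hits)
```

An empty result does not clear the message; it only means none of these patterns matched.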

## Purpose

Outlines are for synthesis; flashcards are for memorization. The bar exam and most law school exams reward fast rule recall. This skill generates cards from your outline (or notes or casebook excerpts), drills them with light spacing, and tracks which rules you've retained and which you keep missing.

**Not a full spaced-repetition system (SRS).** Simple Leitner-style buckets: good enough to study with, light enough to maintain. If you want Anki, use Anki; this is for when you're in chat and want a quick drill.

## Confidence discipline

Same rule as the other content-generating skills:

- If I generate cards from a source you provide (outline, notes, casebook excerpt), the card's Q and A come from that source and need no flag.
- If I generate cards from my own knowledge without a source, I flag every card that states a rule I'm not fully confident in with `[VERIFY: rule — confirm against source]`. Check the rule before you commit to memorizing the card.
- If I don't know an area well, I generate fewer cards rather than inventing rules. Better to have 8 good cards than 20 where 5 are wrong.

## Load context

- `~/.claude/plugins/config/claude-for-legal/law-student/CLAUDE.md` → current classes, weak subjects, existing outlines
- `~/.claude/plugins/config/claude-for-legal/law-student/flashcards/[subject]/cards.md` if it exists (incremental build)
- User-provided source (outline path, notes, casebook excerpt) if given

## Modes

Flag: `--generate | --drill | --review | --stats | --session <n>` (default: prompt)

### `--session <n>` — focused N-card session

For when the student says "let's do 5 cards on Contracts" or runs `/law-student:session Contracts 5 --flashcards`.

- Load `~/.claude/plugins/config/claude-for-legal/law-student/study-plan.yaml` if it exists and read `session_history` for this subject.
- Prioritize: cards previously marked wrong > due cards > new cards.
- Run N cards one at a time per the `--drill` flow.
- At session end, append results to `study-plan.yaml` → `session_history`:

```yaml
session_history:
  - date: 2026-05-08
    subject: Contracts
    type: flashcards
    n_cards: 5
    right: 3
    partial: 1
    wrong: 1
    stuck_topics: [parol-evidence-rule]
```

- If `study-plan.yaml` doesn't exist, write to `~/.claude/plugins/config/claude-for-legal/law-student/session-history.yaml` instead.
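
The session steps above (pick N cards, tally the results, choose the history file) can be sketched as follows. The function names and the `last_result` field are hypothetical. The caller supplies `stuck_topics`. Serializing the entry to YAML is left out.

```python
from collections import Counter
from datetime import date
from pathlib import Path


def pick_cards(cards: list[dict], n: int, today: date) -> list[dict]:
    """Take up to n cards: previously wrong, then due, then new."""

    def rank(card: dict):
        if card["last_result"] == "wrong":  # last_result is a hypothetical field
            return 0
        if card["last_result"] is None:  # never attempted
            return 2
        return 1 if card["next_review"] <= today else None  # None: not due yet

    eligible = [card for card in cards if rank(card) is not None]
    return sorted(eligible, key=rank)[:n]


def session_entry(day: date, subject: str, results: list[tuple[str, str]],
                  stuck_topics: list[str]) -> dict:
    """Build one session_history entry from (topic, self-assessment) pairs."""
    counts = Counter(grade for _, grade in results)
    return {
        "date": day.isoformat(),
        "subject": subject,
        "type": "flashcards",
        "n_cards": len(results),
        "right": counts["right"],
        "partial": counts["partial"],
        "wrong": counts["wrong"],
        "stuck_topics": stuck_topics,
    }


def history_file(config_dir: Path) -> Path:
    """Prefer study-plan.yaml; fall back to session-history.yaml."""
    plan = config_dir / "study-plan.yaml"
    return plan if plan.exists() else config_dir / "session-history.yaml"


entry = session_entry(
    date(2026, 5, 8),
    "Contracts",
    [
        ("offer", "right"),
        ("acceptance", "right"),
        ("consideration", "right"),
        ("mailbox-rule", "partial"),
        ("parol-evidence-rule", "wrong"),
    ],
    ["parol-evidence-rule"],
)
print(entry)
```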

### `--generate` — create cards

**Inputs:**
- Subject (class name or topic)
- Source (outline path, notes, or "use my existing outline from ~/.claude/plugins/config/claude-for-legal/law-student/CLAUDE.md")
- Optional: card count target (default 10-20 per session)

**Card structure:**

```markdown
### Card [N]
**Q:** [question — one concept, one card]
**A:** [answer — the rule, one or two sentences]
**Source:** [outline section, casebook page, class note date]
**Bucket:** new
**Last reviewed:** —
**Next review:** [today's date]
**Notes:** [optional — distinctions, exceptions, traps]
```
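
A minimal sketch of filling in that template for a fresh card. `render_card` and the sample card are hypothetical.

```python
from datetime import date

NEVER_REVIEWED = "\u2014"  # the dash placeholder used in the template


def render_card(number: int, question: str, answer: str, source: str,
                today: date, notes: str = "") -> str:
    """Render a new card; it starts in the `new` bucket and is due today."""
    lines = [
        f"### Card {number}",
        f"**Q:** {question}",
        f"**A:** {answer}",
        f"**Source:** {source}",
        "**Bucket:** new",
        f"**Last reviewed:** {NEVER_REVIEWED}",
        f"**Next review:** {today.isoformat()}",
    ]
    if notes:  # Notes is optional, so skip the line when empty
        lines.append(f"**Notes:** {notes}")
    return "\n".join(lines)


# Hypothetical sample card.
card = render_card(
    1,
    "What standard of care does a negligence defendant generally owe?",
    "That of a reasonably prudent person under the circumstances.",
    "Torts outline, duty section",
    date(2026, 5, 8),
)
print(card)
```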

**Card-writing rules:**
1. **One concept per card.** "Elements of negligence" becomes 4 cards, not 1.
2. **Front is a question, not a topic.** "Negligence duty" bad. "What are the four elements of negligence?" good.
3. **Back is a rule, not a paragraph.** If the answer needs a paragraph, split into multiple cards.
4. **Cite the source** so you can re-check during drill.
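
Rules 2 through 4 can be checked mechanically before a card is saved; rule 1 still takes judgment. `lint_card` is a hypothetical helper, and the two-sentence cap comes from the card template's "one or two sentences."

```python
import re


def lint_card(question: str, answer: str, source: str) -> list[str]:
    """Return a list of card-writing problems (hypothetical helper)."""
    problems = []
    if not question.strip().endswith("?"):
        problems.append("front is not a question")
    # Rough split: abbreviations such as "v." overcount, so treat as a hint.
    sentences = re.split(r"(?<=[.!?])\s+", answer.strip())
    if len(sentences) > 2:
        problems.append("back is too long; split the card")
    if not source.strip():
        problems.append("missing source")
    return problems


problems = lint_card("Negligence duty", "One. Two. Three.", "")
print(problems)
```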

**Citation check.** When cards are generated from my knowledge rather than a source you pasted, the rule and any case/statute cited on the back were generated by an AI model and have not been verified. Before you memorize a card, confirm it against your outline, casebook, or a research tool (Westlaw, CourtListener). A wrong card drilled to mastery is worse than no card.

### `--drill` — study session

**Prioritization:**
1. Cards where `next_review <= today` AND bucket != mastered
2. New cards not yet attempted
3. If no cards due and no new cards: ask if user wants review of mastered cards (for decay prevention)
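
That ordering can be sketched as below. `Card` and `drill_queue` are hypothetical names. It assumes a card counts as "not yet attempted" when it has no last-reviewed date (fresh cards are also due today, so the date alone can't separate the two groups).

```python
from dataclasses import dataclass
from datetime import date
from typing import Optional


@dataclass
class Card:  # hypothetical in-memory form of one card in cards.md
    number: int
    bucket: str
    next_review: date
    last_reviewed: Optional[date] = None  # None: never attempted


def drill_queue(cards: list[Card], today: date) -> tuple[list[Card], bool]:
    """Return (cards to drill, whether to offer a review of mastered cards)."""
    due = [
        c for c in cards
        if c.last_reviewed is not None
        and c.next_review <= today
        and c.bucket != "mastered"
    ]
    fresh = [c for c in cards if c.last_reviewed is None]
    queue = due + fresh
    offer_mastered = not queue and any(c.bucket == "mastered" for c in cards)
    return queue, offer_mastered


today = date(2026, 5, 8)
deck = [
    Card(1, "new", today),
    Card(2, "learning", date(2026, 5, 7), date(2026, 5, 6)),
    Card(3, "review", date(2026, 5, 5), date(2026, 5, 2)),
    Card(4, "mastered", date(2026, 5, 1), date(2026, 4, 24)),
]
queue, offer_mastered = drill_queue(deck, today)
print([c.number for c in queue], offer_mastered)  # [2, 3, 1] False
```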

**Drill flow per card:**
1. Show Q. Wait for answer.
2. User answers (or types "skip" / "don't know").
3. Show A.
4. User self-assesses: `right` / `partial` / `wrong` / `don't know`
5. Update bucket + next review per the table below:

| Self-assessment | Bucket change | Next review |
|---|---|---|
| right | up one (new → learning → review → mastered) | +1d new, +3d learning, +7d review, +21d mastered |
| partial | same bucket | +1d |
| wrong | down one (review → learning; learning → new; new stays new) | today +4h |
| don't know | down one | today +4h |

### `--review` — browse deck

Show all cards in a subject, grouped by bucket. Useful for scanning what's in the deck and manually adjusting card content.

### `--stats` — progress snapshot

Per subject: total cards, bucket distribution, cards due today, cards reviewed this week. Highlight any card that has dropped back to `new` more than twice; those are the stuck concepts worth drilling verbally via `/law-student:socratic-drill`.
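
A rough sketch of the snapshot. `deck_stats` is a hypothetical name, and `drops_to_new` is a hypothetical per-card counter that the card template doesn't include, so it would have to be tracked somewhere (for example, in **Notes**). The caller passes the first day of the week, and mastered cards aren't counted as due, as in the `--drill` prioritization.

```python
from collections import Counter
from datetime import date


def deck_stats(cards: list[dict], today: date, week_start: date) -> dict:
    """Summarize one subject's deck."""
    return {
        "total": len(cards),
        "buckets": dict(Counter(c["bucket"] for c in cards)),
        "due_today": sum(
            c["next_review"] <= today and c["bucket"] != "mastered" for c in cards
        ),
        "reviewed_this_week": sum(
            c["last_reviewed"] is not None and c["last_reviewed"] >= week_start
            for c in cards
        ),
        # drops_to_new is a hypothetical counter of demotions back to "new".
        "stuck": [c["number"] for c in cards if c["drops_to_new"] > 2],
    }


FIELDS = ("number", "bucket", "next_review", "last_reviewed", "drops_to_new")
rows = [
    (1, "new", date(2026, 5, 8), None, 0),
    (2, "new", date(2026, 5, 8), date(2026, 5, 7), 3),
    (3, "review", date(2026, 5, 12), date(2026, 5, 5), 0),
    (4, "mastered", date(2026, 5, 20), date(2026, 4, 29), 0),
]
stats = deck_stats([dict(zip(FIELDS, row)) for row in rows], date(2026, 5, 8), date(2026, 5, 4))
print(stats)
```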

## Integration with other skills

- **outline-builder:** after building or extending an outline, offer to generate flashcards from the new material
- **socratic-drill:** if a card has been wrong 2+ times, route it to `/law-student:socratic-drill` to work through it verbally; flashcards aren't enough for concepts you don't actually understand
- **bar-prep-questions:** subjects with poor flashcard stats are weighted more heavily in MBE drilling

## Storage

```
flashcards/
└── [subject]/
    └── cards.md
```

One markdown file per subject, with bucket and review metadata stored inline on each card. Not optimal for very large decks (>500 cards) but fine for typical law school deck sizes.
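
Because the metadata is inline, loading a deck is a line-by-line scan of `cards.md`. A minimal sketch, assuming each field fits on one line; `parse_cards`, the snake_case keys, and the sample deck are hypothetical.

```python
import re

HEADING = re.compile(r"^### Card (\d+)\s*$")
FIELD = re.compile(r"^\*\*(.+?):\*\*\s*(.*)$")  # e.g. "**Bucket:** new"


def parse_cards(text: str) -> list[dict]:
    """Parse cards.md text into one dict per card (single-line fields only)."""
    cards = []
    for line in text.splitlines():
        if heading := HEADING.match(line):
            cards.append({"number": int(heading.group(1))})
        elif cards and (field := FIELD.match(line)):
            # Assumed key style: "Next review" becomes "next_review".
            key = field.group(1).lower().replace(" ", "_")
            cards[-1][key] = field.group(2)
    return cards


# Hypothetical two-card deck.
SAMPLE = """\
### Card 1
**Q:** What is consideration?
**A:** A bargained-for exchange of legal value.
**Bucket:** learning
**Next review:** 2026-05-09

### Card 2
**Q:** When is a mailed acceptance generally effective?
**A:** On dispatch, under the mailbox rule.
**Bucket:** new
**Next review:** 2026-05-08
"""
cards = parse_cards(SAMPLE)
print([(c["number"], c["bucket"]) for c in cards])  # [(1, 'learning'), (2, 'new')]
```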

## What this skill does not do

- **Replace Anki.** If you already have a flashcard habit, keep it. This is for when you're in chat and want to drill without switching apps.
- **Invent cards to hit a count target.** If I can only generate 8 confident cards from your source, you get 8. Padding with `[VERIFY]`-heavy guesses is worse than a smaller deck.
- **Enforce study discipline.** Missed review days compound; the skill just shows what's due. You decide whether to drill.
- **Teach you the rule.** Cards are for drilling what you've already studied. If a card is consistently wrong, the problem is upstream — use `/law-student:socratic-drill` or re-read the source.
