---
name: session
description: >
  Run a focused N-question study session on a subject (MBE, essay, or
  flashcards). Tracks performance and updates the study plan. Use when the
  user says "run me 10 questions on [subject]", "do a session on [subject]",
  "let's do 5 cards on [subject]", or wants to drill a fixed number of
  questions and have the plan adapt.
argument-hint: "<subject> <n> [--mbe | --essay | --flashcards]"
---

# /session

1. Parse `$ARGUMENTS` for the subject, N, and the optional method flag. If the subject or N is missing, ask:
   > What subject, and how many questions? (e.g., `Evidence 10` or `Contracts 5 --essay`)
2. Load `~/.claude/plugins/config/claude-for-legal/law-student/CLAUDE.md` and read the jurisdiction, exam format, and weak subjects.
3. Load `~/.claude/plugins/config/claude-for-legal/law-student/study-plan.yaml` if it exists. Read `session_history` for this subject to weight subtopics toward where the student has been weak.
4. Route by method flag:
   - `--mbe` (default for bar prep subjects): load the `bar-prep-questions` skill and run N MBE-style questions. Apply jurisdiction handling (see that skill's `## Jurisdiction handling`). Label each question `[UBE/majority]` or `[state-specific]`.
   - `--essay`: load the `bar-prep-questions` skill and run N essay prompts. Grade per the essay-mode rubric.
   - `--flashcards`: load the `flashcards` skill and run N cards in `--drill` mode.
5. Run the N questions one at a time. After each, explain why the answer is right or wrong, and flag which body of rules applies when jurisdictions diverge.
6. At session end, write session results:
   - If `study-plan.yaml` exists: append to `session_history` per the schema in the `study-plan` skill.
   - If not: write to `~/.claude/plugins/config/claude-for-legal/law-student/session-history.yaml`.
7. Report:
   - Score: X/N (percentage)
   - Missed: list with subtopic tags
   - Weak subtopics this session
   - Pattern vs. prior sessions on this subject (only if the history has 2+ prior sessions)
   - What the plan now recommends next
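
The mechanical parts of these steps (argument parsing, method routing, choosing the results file, and the report figures) can be sketched as below. This is a minimal illustration, not the skill's implementation: the function names and `BAR_PREP_SUBJECTS` are hypothetical.

```python
from collections import Counter
from pathlib import Path

# Step 4: method flag -> skill to load.
ROUTES = {
    "--mbe": "bar-prep-questions",
    "--essay": "bar-prep-questions",
    "--flashcards": "flashcards",
}

# Hypothetical: placeholder set, not a complete list of bar prep subjects.
BAR_PREP_SUBJECTS = {"evidence", "contracts"}


def parse_arguments(raw):
    """Hypothetical helper for steps 1 and 4: return (subject, n, method)."""
    tokens = raw.split()
    flags = [t for t in tokens if t in ROUTES]
    words = [t for t in tokens if t not in ROUTES]
    # A trailing integer is N; the remaining words form the subject.
    n = int(words.pop()) if words and words[-1].isdecimal() else None
    subject = " ".join(words) or None
    if flags:
        method = flags[0]
    elif subject and subject.lower() in BAR_PREP_SUBJECTS:
        method = "--mbe"  # default for bar prep subjects
    else:
        method = None  # Step 4 names no default for other subjects.
    return subject, n, method


def results_path(config_dir):
    """Hypothetical helper for step 6: pick the file that receives results."""
    base = Path(config_dir).expanduser()
    plan = base / "study-plan.yaml"
    return plan if plan.exists() else base / "session-history.yaml"


def summarize(results, prior_weak):
    """Hypothetical helper for step 7.

    results: non-empty list of (subtopic, was_correct), one per question.
    prior_weak: one set of weak subtopics per prior session on this subject.
    """
    correct = sum(ok for _, ok in results)
    wrong = Counter(topic for topic, ok in results if not ok)
    # Weak subtopics: up to three where misses clustered.
    weak = sorted(t for t, _ in wrong.most_common(3))
    pattern = None
    if len(prior_weak) >= 2:
        # Recurring misses: weak subtopics also weak in a prior session.
        pattern = [t for t in weak if any(t in s for s in prior_weak)]
    return {
        "score": f"{correct}/{len(results)} ({100 * correct / len(results):.0f}%)",
        "missed": [(i, t) for i, (t, ok) in enumerate(results, 1) if not ok],
        "weak": weak,
        "pattern": pattern,
    }


print(parse_arguments("Contracts 5 --essay"))  # ('Contracts', 5, '--essay')
print(parse_arguments("Evidence 10"))  # ('Evidence', 10, '--mbe')
```

A `None` subject or N is the cue to ask the step 1 question. `pattern` stays `None` with fewer than two prior sessions, which keeps "not enough history" distinct from "no recurring weakness" (an empty list).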
