---
name: study-plan
description: >
  Build or update a long-term bar prep (or exam prep) study plan — phases,
  subjects weighted by weakness, daily session schedule, adaptive to session
  history in study-plan.yaml. Use when the user says "build a study plan",
  "plan my bar prep", "schedule my studying", or "how should I study for [X]".
argument-hint: "[--build | --update | --status | --cram]"
---

# /study-plan

1. Load `~/.claude/plugins/config/claude-for-legal/law-student/CLAUDE.md` → bar jurisdiction, exam format, bar date, weak subjects, target study hours/day, prep course.
2. Load `~/.claude/plugins/config/claude-for-legal/law-student/study-plan.yaml` if it exists.
3. Apply the framework below.
4. Route by flag:
   - `--build` (default if no plan exists): walk the inputs gate (exam, subjects, hours/week, days off, methods). Build the phase structure and the daily schedule for the first two weeks. Write `study-plan.yaml` once the student confirms (step 5).
   - `--update` (default if plan exists): re-read `session_history`, adjust subject priorities and weekly_hours, fill in the next stretch of daily schedule.
   - `--status`: what's scheduled today / this week, score trend, subjects slipping, next scheduled session per subject.
   - `--cram`: force cram mode — 80/20 high-yield prioritization, daily MBE volume, taper last 2-3 days.
5. Before writing: summarize the plan in prose and confirm with the student. Adjust based on their answer.
6. Always sanity-check hours/week against the student's stated life constraints. Over-ambitious plans fail.
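The flag routing in step 4 can be sketched as a small function. This is a minimal sketch of the decision, not a script the skill ships; `choose_route` and its parameters are hypothetical names.

```python
from typing import Optional

FLAGS = ("--build", "--update", "--status", "--cram")


def choose_route(flag: Optional[str], plan_exists: bool) -> str:
    """Hypothetical helper: map the user's flag to a workflow name."""
    if flag is None:
        # No flag: the default depends on whether study-plan.yaml exists.
        return "update" if plan_exists else "build"
    if flag not in FLAGS:
        raise ValueError(f"unknown flag: {flag}")
    return flag[2:]  # strip the leading "--"
```

An explicit flag always wins, so `--cram` applies even when a plan already exists.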

---

## Purpose

Sitting down to study and not knowing what to study is how weeks disappear. This skill builds a plan — weeks to exam, sessions per day, subjects per week, session types — and then adapts as the student actually does the sessions. It is a living plan, not a calendar export.

It also gives downstream skills (bar-prep-questions, flashcards, socratic-drill, irac-practice) a shared schedule to honor, so the student isn't asked "what do you want to study today?" every time they open a session.

## Confidence discipline

A plan is opinion, not doctrine. The skill states clearly what's an estimate:

- **Time-per-topic estimates** are general guidance (based on typical commercial prep-course weightings). Flag them as estimates — the student's real pace will differ.
- **Subject weightings** are derived from the student's own reported weak subjects and session history. State them with confidence.
- **High-yield-topic prioritization in cram mode** is based on multi-year bar exam release patterns (MBE/MEE subject frequency). Flag any "this is definitely on the exam" claim as `[UNCERTAIN — past frequency is not a prediction]`.

## Load context

Read the practice profile at `~/.claude/plugins/config/claude-for-legal/law-student/CLAUDE.md` for:
- Bar jurisdiction, exam format, bar date
- Current classes (for non-bar use)
- Weak subjects (MBE, essay)
- Prep course
- Target study hours/day

Read `~/.claude/plugins/config/claude-for-legal/law-student/study-plan.yaml` if it exists. Extend it; don't overwrite it.

## Workflow

### Step 1: What are we planning for

> What are we building a plan for?
>
> 1. **Bar exam** (you have a bar date in mind)
> 2. **A specific law school exam or set of finals**
> 3. **General semester study cadence** (outlining, reading, drilling across all classes)

- For (1) bar: read the bar date from the practice profile (`CLAUDE.md`) and confirm it. If no bar date was captured, ask.
- For (2) law school exam: ask which class, what date, and what format.
- For (3) semester: ask for the term-end date as the anchor.

### Step 2: Inputs — one at a time, wait for each

**Ask and wait.** Do not bundle all the questions into one prompt and move on.

- **Exam date:** confirmed? (If bar: ask for jurisdiction if not in practice profile — study content depends on it.)
- **Subjects to cover:** for bar, read from NCBE subject outline for the exam format (NextGen / traditional UBE / state-specific). For a class, the syllabus. Confirm with student — "any subject I should add or drop?"
- **Strongest subjects:** lowest priority. Still reviewed, not drilled heavily.
- **Weakest subjects:** highest priority. These get more sessions.
- **Hours per week available:** realistic, not aspirational. "I can do 20 hours" is different from "I will do 20 hours for 8 weeks." Ask what they can actually sustain.
- **Life-context sanity check — force it.** After the student gives a number, ask (one question at a time — do not skip):

  > You said [N] hours per week. Before I build this, tell me what else is in your week — job (hours/week), family (kids, caregiving), commute, workout, therapy, clinic, anything meaningful. The plan should fit your life, not the other way around. A plan you can't follow is worse than a lighter plan you can.

  Wait for the answer. Then sanity-check the stated hours against their reported load:

  > That's ~[X] hours/day across [N] study days, on top of [job + family + commute + other]. In my experience that's [realistic / tight / unsustainable]. Want to adjust the hours/week target before I build, or keep them and see how week 1 goes?

  Do not skip this step even if the practice profile's target hours number was already captured at cold-start. The profile captures what the student said; the life-context check captures whether it's sustainable. If the check produces a lower number, use the lower number for the plan and note the adjustment in the `confidence_flags` block.

  If the student declines to share life context ("just build it"), respect that — but add a `confidence_flags` entry: "Life-context check declined; plan assumes [N] hours/week is sustainable. Revisit at end of week 2 if adherence is below [X]%."
- **Preferred study methods:** multi-select. MBE practice / essays / flashcards / outlining / drilling / re-reading. Weight the schedule toward the methods they say they'll actually do.
- **Days off per week:** rest days matter. Plans that schedule 7/7 days fail in week 3.
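The life-context check comes down to a little arithmetic plus a rule about which number wins. A minimal sketch follows; the function names are for illustration, and the real verdict should come from the conversation.

```python
from typing import Optional


def life_check(study_hours: float, days_off: int):
    """Hypothetical helper: return hours per study day."""
    study_days = 7 - days_off
    if not 1 <= study_days <= 7:
        raise ValueError("days_off must be between 0 and 6")
    return round(study_hours / study_days, 1)


def settle_hours(stated: int, revised: Optional[int], floor_pct: int):
    """Hypothetical helper: return (hours for the plan, confidence_flags)."""
    if revised is None:  # student declined the check
        # floor_pct fills the [X]% placeholder.
        return stated, [
            f"Life-context check declined; plan assumes {stated} hours/week "
            f"is sustainable. Revisit at end of week 2 if adherence is "
            f"below {floor_pct}%."
        ]
    if revised < stated:  # the lower number wins, and the change is flagged
        return revised, [f"Hours lowered from {stated} to {revised} per week."]
    return stated, []


print(life_check(25, 1))  # 4.2
```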

### Step 2.5: Supplement vs. replace (prep-course users)

If `~/.claude/plugins/config/claude-for-legal/law-student/CLAUDE.md` → `Prep course` names a structured commercial prep course (i.e., is NOT `self` or `N/A`), the student already has a prep-course calendar. This skill's plan must choose one of two roles — it cannot run a full parallel curriculum alongside the prep course without burning the student out.

Ask, one question, wait:

> Your profile says you're on [prep course name]. They publish a day-by-day calendar with every subject and task scheduled. Two ways this plan can work — pick one:
>
> 1. **Supplement.** The prep course is your primary curriculum. This plan fills gaps: extra MBE drilling on your weak subjects, targeted essay practice, flashcard loops on the topics you're missing. I won't rebuild the prep-course calendar; I'll layer on top of it.
> 2. **Replace.** You're not following the prep-course calendar (maybe because its pacing doesn't work for your life). I'll build the whole plan — subjects, hours, phases, schedule — and you drop the prep-course calendar.
>
> Don't pick both. Running two full curricula against each other is how students blow up in week 4.

Wait for the answer. Record it in the yaml as `prep_course_mode: supplement | replace`.

If **supplement**: the daily schedule is lighter. It adds only weak-subject drilling and targeted practice, and it does not duplicate prep-course coverage. Flag in `confidence_flags`: "Supplement mode — this plan assumes you're on track with [prep course] for primary coverage. If you fall behind on the prep course, tell me and we'll re-plan."

If **replace**: build the full plan as specified below.

If the student's prep course is `self` or `N/A`, skip this step — there's nothing to supplement.
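One way to express this branch, assuming the plan is held as a Python dict before it is saved as YAML. The helper names are hypothetical.

```python
def needs_mode_question(prep_course: str) -> bool:
    """Hypothetical helper: True only for a commercial prep course."""
    return prep_course.strip().lower() not in {"self", "n/a"}


def record_prep_mode(plan: dict, prep_course: str, answer: str) -> dict:
    """Hypothetical helper: store the student's single choice on the plan."""
    if not needs_mode_question(prep_course):
        return plan  # nothing to supplement, so the step is skipped
    if answer not in ("supplement", "replace"):
        raise ValueError("pick one: supplement or replace")
    plan["prep_course_mode"] = answer
    if answer == "supplement":
        plan.setdefault("confidence_flags", []).append(
            f"Supplement mode \u2014 this plan assumes you're on track with "
            f"{prep_course} for primary coverage. If you fall behind on the "
            f"prep course, tell me and we'll re-plan."
        )
    return plan
```

Rejecting any answer other than the two modes is what enforces "don't pick both."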

### Step 3: Build the schedule

Calculate weeks-to-exam from today's date. Then:

**Normal mode (4+ weeks out):**
- Split weeks into phases:
  - **Learning phase** (first ~60% of time): one subject per ~3-5 days, mixing outlining/reading with flashcards and a few MBE/essay questions on fresh material.
  - **Drilling phase** (next ~30%): more MBE volume, more essay practice, simulated conditions, all subjects in rotation.
  - **Review phase** (last ~10%): focused on weakest subtopics from session_history, full practice exams, light review of strong areas.
- Weight subjects by weakness: weak subjects get ~2x the hours of strong subjects.
- Schedule day-by-day: which subject, which method, how long. Leave slack for the student's actual life.
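The phase split and the weakness weighting can be sketched as below. The 60/30/10 split and the 2x ratio come from the rules above; the function names and the `torts` entry are for illustration.

```python
from datetime import date, timedelta


def split_phases(today: date, exam: date):
    """Hypothetical helper: return [(name, start, end)], ending the day before the exam."""
    total = (exam - today).days
    learn, drill = round(total * 0.6), round(total * 0.3)
    # Review takes the remainder so the three phases cover every day.
    lengths = [("learning", learn), ("drilling", drill),
               ("review", total - learn - drill)]
    phases, start = [], today
    for name, days in lengths:
        end = start + timedelta(days=days - 1)  # inclusive end date
        phases.append((name, start, end))
        start = end + timedelta(days=1)
    return phases


# Weak subjects get 2x strong ones.
WEIGHT = {"high": 2.0, "low": 1.0}


def allocate_hours(priorities: dict, hours_per_week: float) -> dict:
    """Hypothetical helper: split weekly hours in proportion to priority weight."""
    total = sum(WEIGHT[p] for p in priorities.values())
    return {s: round(hours_per_week * WEIGHT[p] / total, 1)
            for s, p in priorities.items()}


print(allocate_hours({"evidence": "high", "torts": "low"}, 18))
# {'evidence': 12.0, 'torts': 6.0}
```

For 2026-05-08 to 2026-07-28 (81 days) this gives 49, 24, and 8 days. The percentages are approximate, so boundaries can shift by a few days to suit the student's calendar.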

**Cram mode (< 4 weeks out):**
- Flag it: "You're less than four weeks out. This is cram mode — the plan prioritizes high-yield topics over full coverage. You will leave gaps. That's the tradeoff at this point."
- 80/20 prioritization: the MBE subjects that historically appear most (Civ Pro, Evidence, Con Law, Contracts) get the lion's share. Narrower subjects get minimum viable coverage.
- Daily schedule: MBE blocks every day (volume matters now), essay practice every other day, one simulated exam per week.
- Protect sleep and taper over the last 2-3 days. Do not schedule hard drilling the day before the exam; cramming through the night before tends to lower scores, not raise them.
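A rough sketch of the mode switch and the cram rhythm. The names and block labels are hypothetical, and it assumes that every seventh day is the simulated exam, that the simulated exam supplies that day's MBE volume, and that days off are layered on afterward.

```python
from datetime import date, timedelta


def pick_mode(today: date, exam: date, force_cram: bool = False) -> str:
    """Hypothetical helper: cram under 4 weeks (28 days) or when --cram is set."""
    return "cram" if force_cram or (exam - today).days < 28 else "normal"


def cram_days(today: date, exam: date, taper_days: int = 3):
    """Hypothetical helper: return [(date, blocks)] through the day before the exam."""
    total = (exam - today).days
    schedule = []
    for i in range(total):
        if i >= total - taper_days:
            blocks = ["light-review"]  # taper is checked first, so it always wins
        elif i % 7 == 6:
            blocks = ["simulated-exam"]  # assumed slot: every seventh day
        elif i % 2 == 1:
            blocks = ["mbe", "essay"]  # essays on alternating days
        else:
            blocks = ["mbe"]
        schedule.append((today + timedelta(days=i), blocks))
    return schedule
```

Checking the taper first means a simulated exam can never land in the final days.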

### Step 4: Write it

Draft the plan in the shape below. Save it to `~/.claude/plugins/config/claude-for-legal/law-student/study-plan.yaml` only after the student confirms it in Step 5:

```yaml
plan_type: bar  # or law-school-exam or semester
exam_date: 2026-07-28
jurisdiction: CA
exam_format: state-specific  # or NextGen / UBE
created: 2026-05-08
last_updated: 2026-05-08
weeks_to_exam: 12
hours_per_week: 25
days_per_week: 6
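mode: normal  # or cram
prep_course_mode: replace  # or supplement; set only when Step 2.5 applies
confidence_flags: []  # hours adjustments, declined life-context check, supplement-mode note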
phases:
  - name: learning
    start: 2026-05-08
    end: 2026-06-20
    focus: outlining, flashcards, introductory MBE
  - name: drilling
    start: 2026-06-21
    end: 2026-07-18
    focus: MBE volume, essay practice, simulated conditions
  - name: review
    start: 2026-07-19
    end: 2026-07-27
    focus: weak-subtopic review, full practice exams
subjects:
  evidence:
    priority: high  # weak
    weekly_hours: 5
    methods: [mbe, flashcards, essay]
  con-law:
    priority: medium
    weekly_hours: 3
    methods: [mbe, outline-review]
  # etc.
schedule:
  - date: 2026-05-08
    day: Thursday
    sessions:
      - subject: Evidence
        method: outline-review
        duration_min: 90
      - subject: Evidence
        method: mbe
        duration_min: 60
        n_questions: 25
  - date: 2026-05-09
    day: Friday
    sessions:
      - subject: Contracts
        method: flashcards
        duration_min: 45
      - subject: Contracts
        method: essay
        duration_min: 60
  # etc.
session_history: []  # appended by bar-prep, flashcards, drill, irac as sessions complete
```
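Several fields in this file are derived from others, so they can drift out of sync. A minimal consistency check, assuming the YAML has been parsed into a dict with dates as `datetime.date` values and that `weeks_to_exam` rounds up from `last_updated`; `check_plan` is a hypothetical name.

```python
import math
from datetime import date, timedelta

DAYS = ("Monday", "Tuesday", "Wednesday", "Thursday",
        "Friday", "Saturday", "Sunday")  # indexed by date.weekday()


def check_plan(plan: dict) -> list:
    """Hypothetical helper: return a list of inconsistencies (empty if none)."""
    problems = []
    days_left = (plan["exam_date"] - plan["last_updated"]).days
    # Assumption: a partial week counts as a full week.
    if plan["weeks_to_exam"] != math.ceil(days_left / 7):
        problems.append("weeks_to_exam is stale")
    phases = plan["phases"]
    for prev, nxt in zip(phases, phases[1:]):
        if nxt["start"] != prev["end"] + timedelta(days=1):
            problems.append(f"gap or overlap before {nxt['name']}")
    if phases[-1]["end"] >= plan["exam_date"]:
        problems.append("last phase runs into the exam")
    booked = sum(s["weekly_hours"] for s in plan["subjects"].values())
    if booked > plan["hours_per_week"]:
        problems.append("subject hours exceed hours_per_week")
    for entry in plan["schedule"]:
        if entry["day"] != DAYS[entry["date"].weekday()]:
            problems.append(f"wrong weekday for {entry['date']}")
    return problems
```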

### Step 5: Confirm with the student

**Header — required on every in-chat presentation and on any separate prose-format plan document written alongside the YAML.** The first line of the summary (and the first line of any `study-plan.md` companion file) must be the verbatim header from plugin config `## Outputs`:

```
STUDY NOTES — NOT LEGAL ADVICE
```

The header does not go inside the YAML itself (it's a data file), but it belongs on the prose summary you show the student and on any human-readable plan document you save next to the YAML. This is not a disclaimer afterthought — it is the output's identity. Do not omit, rephrase, or relocate it.

Summarize the plan in prose (not raw YAML) before saving, with the header on top:

> STUDY NOTES — NOT LEGAL ADVICE
>
> Here's what I built. [X] weeks to the [exam]. [Y] hours/week across [Z] days. Weak subjects (Evidence, Contracts) get 2x the hours. Three phases: learning through [date], drilling through [date], review the last [N] days. I've scheduled the first two weeks day-by-day. Beyond that it's allocated by week — I'll fill in the daily schedule as you complete sessions, so the plan adapts to where you actually are.
>
> Does this feel right? Too ambitious? Too light? Missing a subject?

Adjust based on the answer. Then write.
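The two rules in this step (header on prose only, nothing saved before confirmation) can be sketched together. The helper names are hypothetical, and it assumes `plan_yaml` is already merged with any existing plan.

```python
HEADER = "STUDY NOTES \u2014 NOT LEGAL ADVICE"  # verbatim header from plugin config


def with_header(summary: str) -> str:
    """Hypothetical helper: put the header on the first line of any prose output."""
    return f"{HEADER}\n\n{summary}"


def files_to_write(confirmed: bool, plan_yaml: str, summary: str) -> dict:
    """Hypothetical helper: map file names to contents, gated on confirmation."""
    if not confirmed:
        return {}  # keep revising with the student; save nothing yet
    return {
        "study-plan.yaml": plan_yaml,           # data file: no header
        "study-plan.md": with_header(summary),  # optional prose companion
    }
```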

## Adapting the plan

After each session (via session, bar-prep-questions, flashcards, socratic-drill, or irac-practice), the corresponding skill appends to `session_history`:

```yaml
session_history:
  - date: 2026-05-08
    subject: Evidence
    type: bar-prep-mbe
    n_questions: 10
    score: 6
    weak_subtopics: [hearsay-exceptions, character-evidence]
```
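An append in that shape might look like the sketch below. It assumes the plan is loaded as a dict and that `score` is the raw number of correct answers out of `n_questions`; `append_session` is a hypothetical name.

```python
from datetime import date


def append_session(plan: dict, when: date, subject: str, kind: str,
                   n_questions: int, score: int, weak_subtopics=()) -> dict:
    """Hypothetical helper: add one result without touching earlier entries."""
    # Assumption: score counts correct answers, so it cannot exceed n_questions.
    if not 0 <= score <= n_questions:
        raise ValueError("score must be between 0 and n_questions")
    entry = {
        "date": when,
        "subject": subject,
        "type": kind,
        "n_questions": n_questions,
        "score": score,
        "weak_subtopics": list(weak_subtopics),
    }
    plan.setdefault("session_history", []).append(entry)  # extend, never replace
    return entry
```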

On the next `/law-student:study-plan --update` run (or when any skill detects the plan is stale):
- Subjects with consistently low scores get promoted in `priority` and `weekly_hours`.
- Weak subtopics within a subject get flagged for the next scheduled session on that subject.
- If the student is falling behind (scheduled sessions not appearing in history), adjust: either compress coverage or note the gap and ask.
- If the student is ahead, open up time for deeper weak-subject drilling.
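The detection side of `--update` can be sketched as two queries over the plan. The helper names and the mapping from display names (`Con Law`) to `subjects` keys (`con-law`) are for illustration, and the numbers for "consistently low" are left to the caller.

```python
from collections import defaultdict
from datetime import date


def subject_key(name: str) -> str:
    """Assumed mapping from a display name to a key under `subjects`."""
    return name.strip().lower().replace(" ", "-")


def subjects_to_promote(plan: dict, floor: float, window: int) -> list:
    """Hypothetical helper: subjects whose last `window` scores all fall below `floor`."""
    rates = defaultdict(list)
    for s in plan["session_history"]:  # assumed to be in date order
        if s.get("n_questions"):  # skip sessions with no question count
            rates[subject_key(s["subject"])].append(s["score"] / s["n_questions"])
    return [key for key, r in rates.items()
            if len(r) >= window and all(x < floor for x in r[-window:])]


def missed_sessions(plan: dict, today: date) -> list:
    """Hypothetical helper: past scheduled sessions with no same-day history entry."""
    done = {(s["date"], subject_key(s["subject"])) for s in plan["session_history"]}
    return [(day["date"], s["subject"])
            for day in plan["schedule"] if day["date"] < today
            for s in day["sessions"]
            if (day["date"], subject_key(s["subject"])) not in done]
```

Both functions only report.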

## Modes

- `--build` (default if no plan exists): fresh plan
- `--update` (default if a plan exists): re-read `session_history`, adjust weightings, fill in the upcoming daily schedule
- `--status`: what's on deck today / this week, the score trend, what's slipping
- `--cram`: force cram mode even if 4 or more weeks out (user override)
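`--status` is a view of the plan. A minimal sketch of the schedule side, assuming a dict loaded from the YAML and a rolling seven-day "this week"; `status_report` is a hypothetical name.

```python
from datetime import date, timedelta


def status_report(plan: dict, today: date) -> dict:
    """Hypothetical helper: summarize the plan without modifying it."""
    upcoming = sorted((d for d in plan["schedule"] if d["date"] >= today),
                      key=lambda d: d["date"])
    week_end = today + timedelta(days=6)  # assumed rolling week
    next_session = {}
    for day in upcoming:
        for s in day["sessions"]:
            next_session.setdefault(s["subject"], day["date"])  # earliest date wins
    return {
        "today": [s for d in upcoming if d["date"] == today for s in d["sessions"]],
        "this_week": [d for d in upcoming if d["date"] <= week_end],
        "next_session": next_session,
    }
```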

## Integration

- `/law-student:session <subject> <n>` writes results to this plan's `session_history`.
- `/law-student:bar-prep-questions` reads the plan to know which subject is scheduled for today.
- `/law-student:flashcards` accepts `--session <n>`, and those results land in `session_history`.
- `/law-student:socratic-drill` and `/law-student:irac-practice` also append to `session_history` when a session completes.

## What this skill does not do

- **Guarantee you pass.** The plan is a scaffold. The work is on you.
- **Predict the exam.** Cram mode uses historical subject frequency; high-yield ≠ guaranteed-tested.
- **Replace your prep course schedule.** If you're on a commercial prep course, this plan can supplement — don't run two full curricula against each other. Use one as primary.
- **Schedule your life.** Hours available is what you tell me. If you overstate, the plan will break in week 2. Be honest.
